# Connect Amplitude
Source: https://claude.com/docs/claude-tag/admins/connections/amplitude

Connect Amplitude to Claude Tag with a project API key and secret key, or by signing in with Amplitude, so Claude can answer product-analytics questions.

Connecting Amplitude lets Claude answer product-analytics questions, such as funnel and retention numbers, event segmentation, a user's recent activity, and cohort sizes, in any channel where the connector is on. Claude connects with its own credential, not a person's.

You can connect with a project API key and secret key, which you can limit to read requests, or by signing in as an Amplitude user, which gives Claude Amplitude's MCP tools for creating and editing content as well as reading it.

For the API key route, pair the connector with a plugin that covers Amplitude so Claude knows how to call the REST API. Add the plugin on the [**Skills and plugins**](https://claude.ai/admin-settings/claude-tag?access=plugins) tab. A member's own Amplitude connector on claude.ai is separate from this connector and applies in one-to-one DMs. Claude can also [use that connector in a channel](/docs/claude-tag/concepts/personal-connectors) for that member's own tasks, after the member allows it.

## Choose an API key or Amplitude sign-in

When you select **Amplitude** in the **Add a connector** dialog, the dialog shows two routes under **How Claude authenticates**: **Paste an API key**, which is selected by default, and **Sign in to Amplitude as Claude**. Select a route and click **Continue to Amplitude** to open the connect form for that route.

| Route | What Claude can do | Amplitude data center | What you need |
| :- | :- | :- | :- |
| **API key and secret key** (**Paste an API key**) | Run analytics queries, such as event segmentation, funnels, and retention, through Amplitude's [Dashboard REST API](https://amplitude.com/docs/apis/analytics/dashboard-rest). The setup steps restrict the key pair to read requests. | US or EU | A project API key and a secret key generated for this connector |
| **Amplitude sign-in** (**Sign in to Amplitude as Claude**) | Work with charts, dashboards, cohorts, and experiments through Amplitude's MCP tools, which can create and edit content as well as read it. Claude acts in Amplitude with the signed-in user's roles and project access. | US | A dedicated Amplitude user to sign in as |

Use the API key route when Claude should be limited to read requests. Use it as well when Amplitude hosts your organization's data in its EU data center (you sign in to Amplitude at `app.eu.amplitude.com` rather than `app.amplitude.com`), because **Sign in to Amplitude as Claude** connects to the MCP server for Amplitude's US data center, `https://mcp.amplitude.com/mcp`. Choose Amplitude sign-in when Claude should also build or change content in Amplitude, such as creating a chart or updating a dashboard.
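The choice comes down to two questions: where your data is hosted and whether Claude needs to edit content. This minimal sketch shows the order in which to ask them. The function `choose_route` and its parameters are hypothetical and aren't part of Claude Tag or Amplitude; the host names and route labels come from this page.

```python
EU_SIGN_IN_HOST = "app.eu.amplitude.com"

API_KEY_ROUTE = "Paste an API key"
SIGN_IN_ROUTE = "Sign in to Amplitude as Claude"


def choose_route(sign_in_host: str, needs_edits: bool) -> str:
    """Hypothetical helper: return the label of the route to select."""
    # Check the data center first: the sign-in route reaches only the US MCP server.
    if sign_in_host == EU_SIGN_IN_HOST:
        return API_KEY_ROUTE
    # For US-hosted data, creating or changing content needs Amplitude's MCP tools.
    if needs_edits:
        return SIGN_IN_ROUTE
    # Read-only use fits the key pair, which you restrict to GET requests.
    return API_KEY_ROUTE


print(choose_route("app.amplitude.com", needs_edits=True))
print(choose_route("app.eu.amplitude.com", needs_edits=True))
```

The data center check comes first because it overrides the need to edit: an EU-hosted organization uses the API key route either way.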

With either route, Claude can use the connector in every channel where it's on. The form describes the sign-in option as using Amplitude's MCP connector because, on that route, Claude reaches Amplitude through Amplitude's hosted MCP server. The result is still a connector Claude holds for your organization, not a personal claude.ai connector.

## Get the API key and secret key from Amplitude

The API key route uses two keys from one Amplitude project: the project's API key and a secret key. The connector sends them with HTTP Basic authentication, using the API key as the username and the secret key as the password. Keys belong to a single project, so each credential reaches only that project's data. To connect several Amplitude projects, add a separate key pair and credential for each.
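You don't build the authentication header yourself, but seeing its shape clarifies what the key pair grants. This is a minimal sketch of standard HTTP Basic encoding, with one header per project. The function name, project names, and key values are hypothetical placeholders.

```python
import base64


def basic_auth_header(api_key: str, secret_key: str) -> str:
    """Hypothetical helper: build the value of an HTTP Basic Authorization header."""
    # Basic authentication joins the username and password with a colon.
    pair = f"{api_key}:{secret_key}".encode("utf-8")
    # The joined bytes are Base64-encoded, which is an encoding and not encryption.
    return "Basic " + base64.b64encode(pair).decode("ascii")


# Hypothetical projects and placeholder keys: each project has its own pair.
PROJECT_KEYS = {
    "web": ("web-api-key", "web-secret-key"),
    "mobile": ("mobile-api-key", "mobile-secret-key"),
}

headers = {name: basic_auth_header(*keys) for name, keys in PROJECT_KEYS.items()}
for name, value in headers.items():
    print(name, value)
```

Because Base64 is reversible, anyone who sees the header can recover both keys, so treat it as you would the secret key itself.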

You need the Manager or Admin role in Amplitude to generate keys. Generate a secret key dedicated to this connector and give it a name that identifies Claude, so you can rotate or revoke it without affecting the keys your other tools use. Amplitude shows the secret key's value only once and can't display it again, so copy it as soon as it appears; if you lose it, generate a new secret key.

An Amplitude key pair has no read-only option, and the same pair can also call Amplitude's write and user-deletion endpoints. In the next section you restrict the credential to `GET` requests, so the key pair authenticates read requests only. Read access still covers everything those APIs return for the project, including raw event export and individual users' event streams, so turn the connector on only in channels whose members may see that data.

For the steps to create the keys, see Amplitude's guide to [managing API keys and secret keys](https://amplitude.com/docs/admin/account-management/manage-your-api-keys-and-secret-keys).

## Add the connector with an API key

A saved credential works with every HTTP method wherever the connector is on, and the first Amplitude credential added on the **Claude's connectors** tab is on in every workspace and channel as soon as you save it. To restrict the key pair before any channel can use it, add Amplitude to a new bundle, which applies nowhere until you add places to it.

**1. Create a bundle for Amplitude**

Go to [**Organization settings > Claude Tag > Bundles**](https://claude.ai/admin-settings/claude-tag?access=presets), click **Add**, enter a name such as `Amplitude`, and click **Create**. The bundle's page opens.

**2. Open the Amplitude form**

Under **What's in it**, click **Add**, select **Connector**, and select **Amplitude**. Leave **Paste an API key** selected and click **Continue to Amplitude**. The connect form opens.

**3. Enter the key pair**

With **Use an API token** selected, fill in these fields.

| Field | Value |
| :- | :- |
| Claude's API key | The project's API key from Amplitude |
| Claude's secret key | The secret key you generated for this connector |
| Allowed websites | `amplitude.com` (preset) |

If Amplitude hosts your organization's data in its EU data center (you sign in to Amplitude at `app.eu.amplitude.com` rather than `app.amplitude.com`), replace `amplitude.com` in **Allowed websites** with `analytics.eu.amplitude.com`.

Click **Connect** to save the connector.
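The host for **Allowed websites** follows from the address you use to sign in to Amplitude. This small sketch shows the mapping, using the host names from this page; the `allowed_website` function is hypothetical.

```python
from urllib.parse import urlsplit

# Sign-in host mapped to the host to enter under Allowed websites.
API_HOSTS = {
    "app.amplitude.com": "amplitude.com",
    "app.eu.amplitude.com": "analytics.eu.amplitude.com",
}


def allowed_website(sign_in_url: str) -> str:
    """Hypothetical helper: return the API host for an Amplitude sign-in URL."""
    host = urlsplit(sign_in_url).hostname
    # Fail on an unknown host instead of guessing a data center.
    if host not in API_HOSTS:
        raise ValueError(f"unrecognized Amplitude sign-in host: {host}")
    return API_HOSTS[host]


print(allowed_website("https://app.eu.amplitude.com/"))  # analytics.eu.amplitude.com
```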

**4. Restrict the credential to read requests**

The credential is created with the `/api/` path prefix, which covers Amplitude's REST APIs and keeps the key pair off the rest of `amplitude.com`. Add the method restriction yourself: under **What's in it**, open the menu on the Amplitude row and click **Edit**. In the **Edit connection** dialog, clear **All methods** under **Methods**, select `GET`, and click **Save**.

With the restriction in place, Agent Proxy attaches the key pair only to `GET` requests under `/api/`. A request outside that restriction, such as a write or a user-deletion call, doesn't match the credential, so Agent Proxy never attaches the key pair and the request can't authenticate to Amplitude.
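The rule can be modeled as two checks that must both pass: path prefix and method. This is a simplified sketch, not Agent Proxy's implementation. The function name and the `/api/example` path are hypothetical.

```python
from urllib.parse import urlsplit

PATH_PREFIX = "/api/"
ALLOWED_METHODS = {"GET"}


def credential_matches(method: str, url: str) -> bool:
    """Hypothetical model: True if the request fits the path and method restriction."""
    parts = urlsplit(url)
    return (
        parts.path.startswith(PATH_PREFIX)  # Only paths under /api/ qualify.
        and method.upper() in ALLOWED_METHODS  # Only read requests qualify.
    )


# /api/example is a hypothetical path used for illustration.
print(credential_matches("GET", "https://amplitude.com/api/example"))   # True
print(credential_matches("POST", "https://amplitude.com/api/example"))  # False
print(credential_matches("GET", "https://amplitude.com/docs"))          # False
```

The path prefix alone would let the `POST` request through, which is why you add the method restriction.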

**5. Choose where the bundle applies**

Under **Where it applies**, click **Add place**, choose a workspace or channel under **Where**, and click **Add**. The bundle applies there and in every channel beneath it. Click **Save changes** to save the places.
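To check who gains access before you save, it can help to think of places as a tree. This minimal sketch assumes each channel has one parent workspace; the workspace names, channel names, and `bundle_applies` function are hypothetical.

```python
# Hypothetical layout: each channel maps to the workspace that contains it.
PARENT = {
    "#growth": "product-workspace",
    "#retention": "product-workspace",
    "#deals": "sales-workspace",
}


def bundle_applies(place: str, added_places: set) -> bool:
    """Hypothetical model: True if the place or anything above it was added."""
    current = place
    while current is not None:
        if current in added_places:
            return True
        # Move up one level; a workspace has no parent, which ends the loop.
        current = PARENT.get(current)
    return False


print(bundle_applies("#growth", set()))                  # False
print(bundle_applies("#growth", {"product-workspace"}))  # True
print(bundle_applies("#deals", {"product-workspace"}))   # False
```

Adding a workspace turns the connector on for all of its channels, so add individual channels when only some members may see the project's data.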

Amplitude rate-limits these APIs per project, with a cap on concurrent requests and an hourly budget in which queries that span more days or segments cost more. Claude's queries draw on the same budget as your project's other API clients. If Claude reports that Amplitude returned a rate-limit error (HTTP 429), narrow the date range, drop a group-by, or ask again later. Amplitude's [Dashboard REST API documentation](https://amplitude.com/docs/apis/analytics/dashboard-rest) lists the current limits.
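Because the limits are shared, it can help if your other API clients back off on a 429 instead of retrying immediately. This is a minimal sketch of exponential backoff, a general technique and not a description of how Claude retries. The function, its parameters, the delay values, and the simulated responses are assumptions.

```python
import time
from typing import Callable

RATE_LIMITED = 429


def call_with_backoff(
    send: Callable[[], int],
    max_retries: int = 3,  # Assumed value.
    base_delay: float = 1.0,  # Assumed value, in seconds.
    sleep: Callable[[float], None] = time.sleep,
) -> int:
    """Hypothetical helper: call send() and retry while it returns HTTP 429."""
    status = send()
    for attempt in range(max_retries):
        if status != RATE_LIMITED:
            break
        # Double the wait before each retry.
        sleep(base_delay * 2 ** attempt)
        status = send()
    return status


# Simulate two rate-limited responses followed by a success, recording the waits.
responses = iter([429, 429, 200])
waits = []
final_status = call_with_backoff(lambda: next(responses), sleep=waits.append)
print(final_status, waits)  # 200 [1.0, 2.0]
```

Short waits like these are more likely to help with the concurrency cap than with an exhausted hourly budget, where a cheaper query or a longer pause is the better fix.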

Agent Proxy injects the credential at the network boundary, outside the sandbox. See [how Agent Proxy works](/docs/claude-tag/concepts/agent-identity#agent-proxy).

## Add the connector with Amplitude sign-in

> [!WARNING]
>
> Sign in as a dedicated Amplitude user created for this connector (for example, `claude@yourcompany.example.com`), not with your own account. Anyone in a channel where the connector is on can ask Claude to use it, so everything that user can reach in Amplitude is available to every member of those channels. Because Amplitude's MCP tools can create and edit charts, dashboards, and cohorts as well as read them, give the user the most limited role that covers what the channels need in each project, such as Viewer. A dedicated user also limits Claude to the projects you add that user to and keeps Claude's activity in Amplitude traceable to one account.

This route connects to the MCP server for Amplitude's US data center. If you sign in to Amplitude at `app.eu.amplitude.com`, Amplitude hosts your organization's data in its EU data center, so use the [API key route](#add-the-connector-with-an-api-key) instead.

**1. Open the Amplitude form**

Go to [**Organization settings > Claude Tag > Claude's connectors**](https://claude.ai/admin-settings/claude-tag?access=connectors), click **Add**, and select **Amplitude**. Select **Sign in to Amplitude as Claude** and click **Continue to Amplitude**. The connect form opens.

**2. Sign in as the dedicated user**

The **Sign in to Amplitude as Claude** option shows the MCP server the sign-in grants access to, `https://mcp.amplitude.com/mcp`, and the form sets the connector's allowed host to that server for you.

The first credential you add for a service from the **Claude's connectors** tab is on in every workspace and channel as soon as you save it. To give it narrower reach, see [where a new connector applies](/docs/claude-tag/admins/add-connections#add-a-connection) before you sign in.

Click **Sign in with Amplitude** at the bottom of the form. A sign-in window opens. If your browser blocks pop-ups, allow them for claude.ai and click **Sign in with Amplitude** again. Sign in to Amplitude as the dedicated user and approve access. When the sign-in completes and the window closes, the connector is saved and Amplitude's connector page opens, with the new credential marked **New**.

Amplitude decides what the signed-in user can read and change, and that user's roles and project access apply to every request Claude makes through this connector. The `GET` restriction described for the API key route applies only to that route's key pair. If the sign-in succeeds but Claude reports that Amplitude denied a request, check the dedicated user's role and project access in Amplitude. See [Amplitude MCP](https://amplitude.com/docs/amplitude-ai/amplitude-mcp) for what Amplitude's MCP server can do.

## Verify the connection

In a channel where the connector is on, start a new thread and ask:

```text
@Claude can you reach Amplitude? List a few of our event types.
```

With either route, Claude replies with event types from Amplitude once the connector is live. New threads pick up the connector on their own; in an existing thread, ask Claude to use Amplitude by name.
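If Claude can't list event types on the API key route, one way to isolate the cause is to test the key pair from your own machine. This minimal sketch assumes the Dashboard REST API lists event types at `/api/2/events/list` (confirm the path in Amplitude's documentation). The function names and environment variable names are hypothetical.

```python
import base64
import json
import os
import urllib.request


def build_request(host: str, api_key: str, secret_key: str) -> urllib.request.Request:
    """Hypothetical helper: build an authenticated GET request for the event list."""
    token = base64.b64encode(f"{api_key}:{secret_key}".encode("utf-8")).decode("ascii")
    return urllib.request.Request(
        f"https://{host}/api/2/events/list",  # Assumed endpoint path.
        headers={"Authorization": f"Basic {token}"},
        method="GET",
    )


def fetch_json(request: urllib.request.Request):
    """Hypothetical helper: send the request and parse the JSON body."""
    # urlopen raises urllib.error.HTTPError for responses such as 401 or 429.
    with urllib.request.urlopen(request, timeout=30) as response:
        return json.load(response)


if __name__ == "__main__":
    # Hypothetical variable names; reading them keeps keys out of the source file.
    api_key = os.environ.get("AMPLITUDE_API_KEY")
    secret_key = os.environ.get("AMPLITUDE_SECRET_KEY")
    host = os.environ.get("AMPLITUDE_HOST", "amplitude.com")
    if api_key and secret_key:
        print(json.dumps(fetch_json(build_request(host, api_key, secret_key)), indent=2))
    else:
        print("Set AMPLITUDE_API_KEY and AMPLITUDE_SECRET_KEY to run the check.")
```

This request goes straight to Amplitude and bypasses Agent Proxy. If it succeeds, the keys are valid, and the allowed host, the method restriction, and the places where the bundle applies are the next things to check.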

## Related resources

* [Answer data questions](/docs/claude-tag/users/use-cases/answer-data-questions): the question-to-chart pattern in a Slack thread, shown there with a data warehouse
* [Give Claude access](/docs/claude-tag/admins/add-connections): the full credential-type and allowed-hosts reference
* [Connect a custom service](/docs/claude-tag/admins/connections/custom): for Amplitude APIs the **Amplitude** entry doesn't cover, such as the User Profile API, which lives on `profile-api.amplitude.com` and authenticates with a different header
* Amplitude's [API authentication](https://amplitude.com/docs/apis/authentication), [API key and secret key management](https://amplitude.com/docs/admin/account-management/manage-your-api-keys-and-secret-keys), and [Amplitude MCP](https://amplitude.com/docs/amplitude-ai/amplitude-mcp) documentation