# Connect Asana
Source: https://claude.com/docs/claude-tag/admins/connections/asana

Connect Asana to Claude Tag so it can file tasks and read project status. This page covers the dedicated account to create, the token field to fill in, and the URL to allow.

Connecting Asana lets Claude file tasks and pull project status in any channel where the connector is on. Claude connects with its own credential, not a person's.

Pair this connector with the Asana plugin from Anthropic's plugin marketplace so Claude knows how to call the API. This connector calls Asana's HTTP API. It isn't an MCP server or a member's personal claude.ai connector.
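
For a sense of what those HTTP calls look like, here is a minimal sketch that builds, but doesn't send, one request to file a task and one to read a project's status. The base URL, the endpoint paths, the `data` envelope, and the `current_status_update` field are assumptions based on Asana's public API. The helper names and the project ID are hypothetical, and the plugin's actual calls may differ.

```python
import json
import urllib.request

# Assumption: base URL of Asana's public REST API.
API_BASE = "https://app.asana.com/api/1.0"


def build_create_task(name: str, project_gid: str) -> urllib.request.Request:
    """Hypothetical helper: build a request that files a task in one project."""
    # Assumption: Asana expects the payload wrapped in a "data" object.
    payload = {"data": {"name": name, "projects": [project_gid]}}
    return urllib.request.Request(
        f"{API_BASE}/tasks",
        data=json.dumps(payload).encode("utf-8"),
        headers={"Content-Type": "application/json"},
        method="POST",
    )


def build_get_project_status(project_gid: str) -> urllib.request.Request:
    """Hypothetical helper: build a request for a project's name and latest status."""
    # Assumption: current_status_update holds the most recent status update.
    query = "opt_fields=name,current_status_update"
    return urllib.request.Request(f"{API_BASE}/projects/{project_gid}?{query}")


# "12345" is a placeholder project ID. Nothing is sent over the network here.
create_task = build_create_task("Fix the login redirect", "12345")
read_status = build_get_project_status("12345")
```

Both requests go to `app.asana.com` and neither sets a token, so Asana would need a credential attached before it accepts them.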

## Create the credential in Asana

Whatever your Asana plan, create the personal access token from a dedicated Asana seat for Claude, and give that seat access to only the projects and teams Claude needs. Per Asana's guidance, avoid service account tokens, which carry organization-wide access.

Asana's own guide for creating the credential is at [developers.asana.com](https://developers.asana.com/docs/personal-access-token).
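
Before you add the token to Claude, you can check that it belongs to the dedicated seat and not to a person. This minimal sketch assumes Asana's `/users/me` endpoint, bearer authentication, and a response with `name` and `workspaces` fields. The `ASANA_PAT` environment variable and the helper names are hypothetical.

```python
import json
import os
import urllib.request


def build_whoami(token: str) -> urllib.request.Request:
    """Hypothetical helper: build a request for the account that owns the token."""
    # Assumption: /users/me returns the authenticated user.
    return urllib.request.Request(
        "https://app.asana.com/api/1.0/users/me",
        headers={"Authorization": f"Bearer {token}"},
    )


def summarize_user(payload: dict) -> str:
    """Hypothetical helper: format the account name and its workspace names."""
    # Assumption: the response has the shape {"data": {"name": ..., "workspaces": [...]}}.
    user = payload["data"]
    workspaces = ", ".join(w["name"] for w in user.get("workspaces", []))
    return f"{user['name']} ({workspaces})"


# ASANA_PAT is a hypothetical variable name. The call is skipped when it's unset.
token = os.environ.get("ASANA_PAT")
if token:
    with urllib.request.urlopen(build_whoami(token), timeout=10) as response:
        print(summarize_user(json.load(response)))
```

If the printed name is a person's, create the token again while signed in as the dedicated seat. Reading the token from the environment keeps it out of the script file.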

## Add the connector

Go to [**Organization settings > Claude Tag > Claude's connectors**](https://claude.ai/admin-settings/claude-tag?access=connectors), click **Add**, and select **Asana**. Fill in these fields in the connect form.

| Field | Value |
| :- | :- |
| Claude's personal access token | The personal access token from Asana |
| Allowed websites | `app.asana.com` (preset) |

If the connect form offers to include the Asana plugin, leave that box selected; otherwise, add the plugin on the [**Skills and plugins**](https://claude.ai/admin-settings/claude-tag?access=plugins) tab.

The first credential you add for a service from the **Claude's connectors** tab is on in every workspace and channel as soon as you save it. To give it narrower reach, see [where a new connector applies](/docs/claude-tag/admins/add-connections#add-a-connection) before you save. Click **Connect** to save the connector.

The Agent Proxy injects the credential at the network boundary, outside the sandbox. See [how Agent Proxy works](/docs/claude-tag/concepts/agent-identity#agent-proxy).
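
As a rough model of that boundary, this sketch adds the token only to requests bound for the allowed website. It illustrates the idea and isn't the Agent Proxy's implementation. The function name is hypothetical.

```python
from urllib.parse import urlsplit

# The preset value of the "Allowed websites" field.
ALLOWED_HOSTS = {"app.asana.com"}


def inject_credential(url: str, headers: dict, token: str) -> dict:
    """Hypothetical proxy step: return the headers, with the token added only for an allowed website."""
    parts = urlsplit(url)
    if parts.hostname not in ALLOWED_HOSTS:
        return dict(headers)
    # Bearer authentication. A new dict leaves the caller's headers unchanged.
    return {**headers, "Authorization": f"Bearer {token}"}


# The sandbox builds its request with a placeholder instead of the token.
sandbox_headers = {"Authorization": "Bearer placeholder", "Accept": "application/json"}

# The proxy side holds the token ("example-token" is a placeholder) and adds it on the way out.
forwarded_headers = inject_credential(
    "https://app.asana.com/api/1.0/tasks", sandbox_headers, "example-token"
)
```

In this model the token appears only in the forwarded headers, never in the ones the sandbox built.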

## Verify the connection

In a channel where the connector is on, start a new thread and ask:

```text
@Claude what can you access from this channel?
```

Asana appears in Claude's reply once the connector is live. New threads pick up the connector on their own; in an existing thread, ask Claude to use Asana by name.

## Related resources

* [What this connection adds](/docs/claude-tag/users/use-cases/track-projects): the issue tracking use cases
* [Give Claude access](/docs/claude-tag/admins/add-connections): the full credential-type and allowed-hosts reference