# Connect Jira and Confluence
Source: https://claude.com/docs/claude-tag/admins/connections/atlassian

Connect Atlassian Cloud to Claude Tag so it can read and update Jira issues and search Confluence pages.

Connecting Atlassian Cloud lets Claude read and search Confluence pages and read, comment on, and update Jira issues in any channel where the connector is on. One credential covers both products on the same Atlassian site.

This connector calls the Jira and Confluence HTTP APIs. It isn't an MCP server or a member's personal claude.ai connector. Pair it with plugins that cover Jira and Confluence so Claude knows how to call those APIs. Add the plugins on the [**Skills and plugins**](https://claude.ai/admin-settings/claude-tag?access=plugins) tab.

## Create the credential in Atlassian

Create a dedicated Atlassian account for Claude (for example `claude@yourcompany.example.com`) and add it to the Jira projects and Confluence spaces it should reach. The connector can read whatever this account can read, so a dedicated account limits Claude's reach to exactly what you grant it.

Sign in as that account and create an API token at [id.atlassian.com/manage-profile/security/api-tokens](https://id.atlassian.com/manage-profile/security/api-tokens). Atlassian shows the token once; store it somewhere you can retrieve it. Atlassian API tokens expire, with a maximum lifetime of one year, so plan to create a new token and rotate the connector's credential before the old one lapses.
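
To turn a token's expiry date into a rotation deadline, subtract a lead time. Here is a minimal sketch; the 30-day lead time, the example expiry date, and the `rotate_by` and `needs_rotation` helpers are hypothetical choices, not Atlassian or Claude Tag requirements.

```python
from datetime import date, timedelta

# Assumption: 30 days is a hypothetical buffer; pick one that suits your team.
LEAD_TIME = timedelta(days=30)


def rotate_by(expires_on: date) -> date:
    """Hypothetical helper: the date by which to rotate the credential."""
    return expires_on - LEAD_TIME


def needs_rotation(expires_on: date, today: date) -> bool:
    """Hypothetical helper: True once today reaches the rotation deadline."""
    return today >= rotate_by(expires_on)


# Hypothetical expiry date; use the one you set when creating the token.
print(rotate_by(date(2031, 3, 31)))  # 2031-03-01
```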

> [!NOTE]
>
> Create the API token without scopes. Atlassian accepts tokens with scopes, including service account tokens, only at its `api.atlassian.com` gateway. The **Jira & Confluence** entry sends the token to your site's hostname, so it can't use them.

If your organization requires tokens with scopes, see [Connect a token with scopes through the Atlassian gateway](#connect-a-token-with-scopes-through-the-atlassian-gateway).
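
Before you add the connector, you can check that a token without scopes works at your site's hostname and see what the dedicated account can reach. This is a minimal sketch, assuming the Jira Cloud `/rest/api/3/project/search` and Confluence Cloud `/wiki/api/v2/spaces` endpoints and their `values` and `results` response fields. The `basic_request` helper and the environment variable names are hypothetical.

```python
import base64
import json
import os
from urllib.request import Request, urlopen


def basic_request(site: str, path: str, email: str, token: str) -> Request:
    """Hypothetical helper: build a GET request with Basic auth (email:token)."""
    pair = base64.b64encode(f"{email}:{token}".encode("utf-8")).decode("ascii")
    return Request(
        f"https://{site}{path}",
        headers={"Authorization": f"Basic {pair}", "Accept": "application/json"},
    )


# Hypothetical variable names; nothing is sent unless a token is set.
token = os.environ.get("ATLASSIAN_API_TOKEN")
if token:
    site = os.environ["ATLASSIAN_SITE"]  # such as your-domain.atlassian.net
    email = os.environ["ATLASSIAN_EMAIL"]
    # Assumed endpoints and list fields; only the first page is read.
    checks = [
        ("Jira projects", "/rest/api/3/project/search", "values"),
        ("Confluence spaces", "/wiki/api/v2/spaces", "results"),
    ]
    for label, path, field in checks:
        with urlopen(basic_request(site, path, email, token)) as resp:
            keys = [item["key"] for item in json.load(resp)[field]]
        print(f"{label}: {keys}")
```

If the lists include projects or spaces Claude shouldn't see, narrow the account's access in Atlassian before you connect it.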

## Add the connector

Go to [**Organization settings > Claude Tag > Claude's connectors**](https://claude.ai/admin-settings/claude-tag?access=connectors), click **Add**, and select **Jira & Confluence**. Leave **Paste an API key** selected and click **Continue to Jira & Confluence**.

In the connect form, with **Use an API token** selected, enter the dedicated account's email address, the API token from Atlassian, and your own site's hostname, such as `your-domain.atlassian.net`. Claude sends the token only to that site.

The first credential you add for a service from the **Claude's connectors** tab is on in every workspace and channel as soon as you save it. To give it narrower reach, see [where a new connector applies](/docs/claude-tag/admins/add-connections#add-a-connection) before you save the connector. Click **Connect** to save the connector.

The Agent Proxy injects the credential at the network boundary, outside the sandbox. See [how Agent Proxy works](/docs/claude-tag/concepts/agent-identity#agent-proxy).
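
As a rough mental model, a request leaves the sandbox without the real credential, and the credential is attached only when the destination is the configured site. The sketch below illustrates that idea. It isn't Agent Proxy's code.

```python
from urllib.parse import urlsplit


def inject_credential(
    url: str, headers: dict[str, str], site: str, authorization: str
) -> dict[str, str]:
    """Hypothetical model of injection at the boundary, not the real proxy."""
    parts = urlsplit(url)
    outbound = dict(headers)  # copy, so the sandbox's headers never hold the secret
    # The token is sent only to the configured site.
    if parts.hostname == site:
        outbound["Authorization"] = authorization
    return outbound


SITE = "your-domain.atlassian.net"
SECRET = "Basic placeholder"  # placeholder value, held outside the sandbox

own = inject_credential(f"https://{SITE}/rest/api/3/myself", {}, SITE, SECRET)
other = inject_credential("https://other.atlassian.net/", {}, SITE, SECRET)
print("Authorization" in own, "Authorization" in other)  # True False
```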

> [!NOTE]
>
> The **Jira & Confluence** entry doesn't cover Atlassian Data Center (self-hosted), because Data Center authenticates with a personal access token sent as a Bearer header. Add a Data Center instance as a [custom connector](/docs/claude-tag/admins/connections/custom) with the **Bearer** credential type and your instance's hostname under **Allowed websites**. In an Anthropic-hosted environment, the instance must be reachable from the public internet.
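
For a Data Center instance, you can try the personal access token as a Bearer header before you create the custom connector. This is a minimal sketch, assuming Jira Data Center serves `/rest/api/2/myself` at the root of the host (no context path) and returns a `displayName` field. The `bearer_request` helper and the environment variable names are hypothetical.

```python
import json
import os
from urllib.request import Request, urlopen


def bearer_request(host: str, path: str, pat: str) -> Request:
    """Hypothetical helper: build a GET request that sends the token as Bearer."""
    return Request(
        f"https://{host}{path}",
        headers={"Authorization": f"Bearer {pat}", "Accept": "application/json"},
    )


# Hypothetical variable names; nothing is sent unless a token is set.
pat = os.environ.get("JIRA_DC_PAT")
if pat:
    host = os.environ["JIRA_DC_HOST"]  # the hostname for Allowed websites
    # Assumed endpoint: returns the account that owns the token.
    with urlopen(bearer_request(host, "/rest/api/2/myself", pat)) as resp:
        print(json.load(resp)["displayName"])
```

Running it from outside your corporate network also gives a rough check that the instance is reachable from the public internet.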

## Connect a token with scopes through the Atlassian gateway

If your organization requires tokens with scopes, connect through the gateway instead of the **Jira & Confluence** entry. Add the gateway connector inside a new bundle. A new bundle applies nowhere until you add places to it, so no channel can use the token before then.

**1. Create a bundle for the gateway**

Go to [**Organization settings > Claude Tag > Bundles**](https://claude.ai/admin-settings/claude-tag?access=presets), click **Add**, enter a name such as `Atlassian gateway`, and click **Create**. The bundle's page opens.

**2. Add the gateway connector**

Under **What's in it**, click **Add**, select **Connector**, and select **Custom connector**. In the [custom connector](/docs/claude-tag/admins/connections/custom) form:

* Enter a **Name**.
* Choose the **Basic** credential type.
* Enter the dedicated account's email as the **Username** and the API token as the **Password**.
* Enter `api.atlassian.com` under **Allowed websites**.

Under **Path prefixes**, add `/ex/jira/<cloud-id>/` and `/ex/confluence/<cloud-id>/`, using the same lowercase cloud ID in both. Find your cloud ID at `https://<your-site>.atlassian.net/_edge/tenant_info`. The cloud ID in a gateway request's path determines which Atlassian site the request reaches. For that reason, you can't save a connector on this host without path prefixes for one site, even though the form marks the field optional. Click **Connect** to save the connector.

**3. Choose where the bundle applies**

Under **Where it applies**, click **Add place**, choose a workspace or channel under **Where**, and click **Add**. Click **Save changes** to save the places.
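
The path prefixes in step 2 can be derived from the cloud ID. This minimal sketch looks up the ID, builds both prefixes, and shows how a prefix match pins gateway requests to one site. It assumes `tenant_info` returns JSON with a `cloudId` field. The helper names and the environment variable are hypothetical, and `in_scope` is only an approximation of how prefixes are enforced.

```python
import json
import os
from urllib.parse import urlsplit
from urllib.request import urlopen


def fetch_cloud_id(site: str) -> str:
    """Hypothetical helper; assumes the response has a cloudId field."""
    with urlopen(f"https://{site}/_edge/tenant_info") as resp:
        return json.load(resp)["cloudId"]


def path_prefixes(cloud_id: str) -> list[str]:
    """Both prefixes use the same cloud ID, in lowercase."""
    cloud_id = cloud_id.lower()
    return [f"/ex/jira/{cloud_id}/", f"/ex/confluence/{cloud_id}/"]


def in_scope(url: str, prefixes: list[str]) -> bool:
    """Assumed model: gateway host plus a path that starts with a prefix."""
    parts = urlsplit(url)
    return parts.hostname == "api.atlassian.com" and parts.path.startswith(
        tuple(prefixes)
    )


# Hypothetical variable name; no request is made unless it is set.
site = os.environ.get("ATLASSIAN_SITE")
if site:
    for prefix in path_prefixes(fetch_cloud_id(site)):
        print(prefix)
```

In this model, a request whose path carries another site's cloud ID matches neither prefix, even though it goes to the same `api.atlassian.com` host.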

Atlassian documents [tokens with scopes](https://support.atlassian.com/atlassian-account/docs/manage-api-tokens-for-your-atlassian-account/), [service account tokens](https://support.atlassian.com/user-management/docs/manage-api-tokens-for-service-accounts/), and [how to find your site's cloud ID](https://support.atlassian.com/jira/kb/retrieve-my-atlassian-sites-cloud-id/).

## Verify the connection

Start a new thread in a channel where the connector is on, and ask Claude to fetch one issue or page by key or URL. The call appears under the dedicated account in Atlassian's audit log.

```text
@Claude can you read PROJ-123 from Jira?
```

New threads pick up the connector on their own; in an existing thread, ask Claude to use the service by name.
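
If Claude can't read the issue, fetching it yourself with the same credential helps separate an account permission problem from a connector problem. This is a minimal sketch for a token without scopes, assuming Jira Cloud's `/rest/api/3/issue/{key}` endpoint and its `fields.summary` response shape. The `issue_request` helper and the environment variable names are hypothetical.

```python
import base64
import json
import os
from urllib.error import HTTPError
from urllib.parse import quote
from urllib.request import Request, urlopen


def issue_request(site: str, key: str, email: str, token: str) -> Request:
    """Hypothetical helper: request one issue's summary with Basic auth."""
    pair = base64.b64encode(f"{email}:{token}".encode("utf-8")).decode("ascii")
    # Assumed endpoint; fields=summary keeps the response small.
    url = f"https://{site}/rest/api/3/issue/{quote(key, safe='')}?fields=summary"
    return Request(
        url,
        headers={"Authorization": f"Basic {pair}", "Accept": "application/json"},
    )


# Hypothetical variable names; nothing is sent unless a token is set.
token = os.environ.get("ATLASSIAN_API_TOKEN")
if token:
    req = issue_request(
        os.environ["ATLASSIAN_SITE"], "PROJ-123", os.environ["ATLASSIAN_EMAIL"], token
    )
    try:
        with urlopen(req) as resp:
            print(json.load(resp)["fields"]["summary"])
    except HTTPError as err:
        # An error here points at the token, the key, or the account's access.
        print(f"Jira returned HTTP {err.code}")
```

If this call succeeds but Claude's doesn't, check the connector's hostname and where it applies.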

## Related resources

* [Custom connector](/docs/claude-tag/admins/connections/custom): for a setup the **Jira & Confluence** entry doesn't cover, such as a self-hosted Data Center instance
* [Give Claude access](/docs/claude-tag/admins/add-connections): the full connection model and how to scope a dedicated account