# Connect BigQuery
Source: https://claude.com/docs/claude-tag/admins/connections/bigquery

Connect BigQuery to Claude Tag so it can run read-only queries on your datasets, using a GCP service-account key.

Connecting BigQuery lets Claude run queries against your datasets in any channel where the connector is on. Claude connects with its own credential, not a person's.

This connector calls BigQuery's HTTP API, and it's separate from members' personal claude.ai connectors. Pair it with a plugin that covers BigQuery so Claude knows how to form and run queries; without one, Claude can reach the API but has to work out the request shape on its own. Add the plugin on the [**Skills and plugins**](https://claude.ai/admin-settings/claude-tag?access=plugins) tab.
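
To make "request shape" concrete, here is a minimal sketch of one such request, assuming BigQuery's `jobs.query` REST method. A plugin may teach Claude other calls, and the project ID and the `build_query_request` helper are hypothetical.

```python
import json
from urllib.request import Request


def build_query_request(project_id: str, sql: str) -> Request:
    """Hypothetical helper: build, but don't send, a jobs.query request."""
    url = f"https://bigquery.googleapis.com/bigquery/v2/projects/{project_id}/queries"
    body = {
        "query": sql,
        "useLegacySql": False,  # Run the query as GoogleSQL, not legacy SQL.
    }
    # The bearer value here is a placeholder: with this connector, the access
    # token is injected at the network boundary.
    return Request(
        url,
        data=json.dumps(body).encode(),
        headers={
            "Authorization": "Bearer placeholder",
            "Content-Type": "application/json",
        },
        method="POST",
    )


# "example-project" is a hypothetical project ID.
request = build_query_request("example-project", "SELECT 1")
print(request.get_method(), request.full_url)
print(request.data.decode())
```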

## Create the credential in Google Cloud

Create a dedicated service account for the agent in the Google Cloud project that holds your BigQuery data, then create a JSON key for it. Google's guides cover [creating a service account](https://cloud.google.com/iam/docs/service-accounts-create) and [creating a service account key](https://cloud.google.com/iam/docs/keys-create-delete).
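
If you prefer the command line, both steps can be sketched as `gcloud` commands. This script only prints them for review. It assumes you have the `gcloud` CLI and permission to create service accounts and keys; the project ID, account name, display name, and key file name are hypothetical.

```python
import shlex

# Hypothetical values: replace them with your own.
PROJECT_ID = "example-project"
ACCOUNT_ID = "claude-tag-bigquery"
KEY_FILE = "claude-tag-bigquery-key.json"


def credential_commands(project_id: str, account_id: str, key_file: str) -> list[list[str]]:
    """Hypothetical helper: return the commands that create the account and its key."""
    email = f"{account_id}@{project_id}.iam.gserviceaccount.com"
    return [
        # Create a service account used only by the agent.
        ["gcloud", "iam", "service-accounts", "create", account_id,
         f"--project={project_id}", "--display-name=Claude Tag BigQuery"],
        # Create a key for it (JSON is the default format) and save it to key_file.
        ["gcloud", "iam", "service-accounts", "keys", "create", key_file,
         f"--iam-account={email}", f"--project={project_id}"],
    ]


for command in credential_commands(PROJECT_ID, ACCOUNT_ID, KEY_FILE):
    print(shlex.join(command))  # Quote arguments so the line is safe to paste.
```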

## Grant access to specific datasets

You scope what Claude can read on the Google Cloud side, through the service account's role grants. The connector itself has no dataset setting. Grant the service account two roles:

* **BigQuery Data Viewer** (`roles/bigquery.dataViewer`) on each dataset Claude should query. Grant it on the specific datasets, not on the project, so Claude can read only those datasets.
* **BigQuery Job User** (`roles/bigquery.jobUser`) on the project, so the service account can run query jobs.

Together the two grants let Claude run read-only queries against those datasets. To widen or narrow access later, edit the dataset grants in Google Cloud; the connector needs no change.
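
One way to apply the two grants is sketched here, assuming the `bq` and `gcloud` CLIs. It uses BigQuery's `GRANT ... ON SCHEMA` statement for the dataset-level role and an IAM policy binding for the project-level role, and it only prints the commands. The project, service account, and dataset names are hypothetical.

```python
import shlex

# Hypothetical values: replace them with your own.
PROJECT_ID = "example-project"
SA_EMAIL = "claude-tag-bigquery@example-project.iam.gserviceaccount.com"
DATASETS = ["sales", "marketing"]


def grant_commands(project_id: str, sa_email: str, datasets: list[str]) -> list[list[str]]:
    """Hypothetical helper: return commands for the dataset and project grants."""
    member = f"serviceAccount:{sa_email}"
    commands = []
    for dataset in datasets:
        # Data Viewer goes on each dataset (a "schema" in SQL), not on the project.
        sql = (
            "GRANT `roles/bigquery.dataViewer` "
            f'ON SCHEMA `{project_id}`.{dataset} TO "{member}"'
        )
        commands.append(
            ["bq", f"--project_id={project_id}", "query", "--use_legacy_sql=false", sql]
        )
    # Job User goes on the project so the account can run query jobs.
    commands.append(
        ["gcloud", "projects", "add-iam-policy-binding", project_id,
         f"--member={member}", "--role=roles/bigquery.jobUser", "--condition=None"]
    )
    return commands


for command in grant_commands(PROJECT_ID, SA_EMAIL, DATASETS):
    print(shlex.join(command))
```

To narrow access later, the matching `REVOKE ... ON SCHEMA ... FROM` statement removes a single dataset grant.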

## Add the connector

Go to [**Organization settings > Claude Tag > Claude's connectors**](https://claude.ai/admin-settings/claude-tag?access=connectors), click **Add**, and select **BigQuery**.

The first credential you add for a service from the **Claude's connectors** tab is turned on in every workspace and channel as soon as you save it. To give it narrower reach, see [where a new connector applies](/docs/claude-tag/admins/add-connections#add-a-connection) before you save the connector.

In the connect form, paste the full contents of the JSON key file you created in Google Cloud into **Claude's service account key (JSON)**, then click **Connect** to save the connector.
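
Because the form expects the whole file, a quick local check can catch a truncated copy or the wrong kind of credential. This is a minimal sketch that looks for standard fields of a Google service-account key; which fields the connect form itself validates isn't documented here, so the field list and the `check_key_text` helper are assumptions.

```python
import json

# Assumption: these standard key-file fields are enough for a sanity check.
REQUIRED_FIELDS = ("project_id", "private_key_id", "private_key", "client_email", "token_uri")


def check_key_text(text: str) -> list[str]:
    """Hypothetical helper: return a list of problems, empty if none are found."""
    try:
        key = json.loads(text)
    except json.JSONDecodeError as exc:
        # A partial copy usually fails here.
        return [f"not valid JSON: {exc.msg}"]
    if not isinstance(key, dict):
        return ["expected a JSON object"]
    problems = []
    if key.get("type") != "service_account":
        problems.append('"type" is not "service_account"')
    # Report field names only, so no secret values are printed.
    problems += [f"missing field: {name}" for name in REQUIRED_FIELDS if not key.get(name)]
    return problems


# A deliberately incomplete, hypothetical key.
print(check_key_text('{"type": "service_account", "project_id": "example-project"}'))
```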

The access tokens Claude gets from this key carry only Google's `cloud-platform.read-only` scope, so Google refuses BigQuery API calls that create or delete tables or run load jobs. Queries still run with whatever the service account's roles allow, so the [dataset roles](#grant-access-to-specific-datasets) decide what a query can reach.

Agent Proxy exchanges the service-account key for an access token and injects it at the network boundary; the model and the sandbox are not given the key. See [how Agent Proxy works](/docs/claude-tag/concepts/agent-identity#agent-proxy).
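
To show where the read-only scope enters a key-for-token exchange, here is a sketch of Google's standard OAuth 2.0 JWT bearer flow for service accounts. The email address is hypothetical, and the signer is a placeholder for a real RS256 signature made with the key's `private_key`.

```python
import base64
import json
import time
from typing import Callable
from urllib.parse import urlencode

SCOPE = "https://www.googleapis.com/auth/cloud-platform.read-only"
TOKEN_URI = "https://oauth2.googleapis.com/token"


def b64url(data: bytes) -> str:
    """Base64url-encode without padding, as JWTs require."""
    return base64.urlsafe_b64encode(data).rstrip(b"=").decode()


def token_request_body(client_email: str, sign: Callable[[bytes], bytes], now: int) -> str:
    """Hypothetical helper: build the form body to POST to TOKEN_URI."""
    header = {"alg": "RS256", "typ": "JWT"}
    claims = {
        "iss": client_email,
        "scope": SCOPE,  # The issued token is limited to this scope.
        "aud": TOKEN_URI,
        "iat": now,
        "exp": now + 3600,  # The assertion is valid for one hour.
    }
    signing_input = ".".join(b64url(json.dumps(part).encode()) for part in (header, claims))
    assertion = f"{signing_input}.{b64url(sign(signing_input.encode()))}"
    return urlencode({
        "grant_type": "urn:ietf:params:oauth:grant-type:jwt-bearer",
        "assertion": assertion,
    })


# Placeholder signer: Google would reject this; a real one signs with the private key.
body = token_request_body(
    "claude-tag-bigquery@example-project.iam.gserviceaccount.com",
    lambda data: b"placeholder-signature",
    int(time.time()),
)
print(body)
```

Only the signing step needs the private key.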

## Verify the connection

In a channel where the connector is on, start a new thread and ask:

```text wrap theme={null}
@Claude what can you access from this channel?
```

BigQuery appears in the list once the connector is live. New threads pick up the connector on their own; in an existing thread, ask Claude to use BigQuery by name.

Then confirm a query runs against a dataset you granted:

```text wrap theme={null}
@Claude how many rows are in <dataset>.<table>?
```
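
To cross-check Claude's answer, you can count the rows yourself. This sketch prints an equivalent `bq` command and parses its result, assuming the `bq` CLI returns JSON as a list of row objects. The project, dataset, table, and helper names are hypothetical.

```python
import json
import shlex


def count_command(project_id: str, dataset: str, table: str) -> list[str]:
    """Hypothetical helper: return a bq command that counts a table's rows."""
    sql = f"SELECT COUNT(*) AS row_count FROM `{project_id}.{dataset}.{table}`"
    # --quiet suppresses job status updates; --format=json makes the result parseable.
    return ["bq", f"--project_id={project_id}", "--quiet", "--format=json",
            "query", "--use_legacy_sql=false", sql]


def parse_row_count(stdout: str) -> int:
    """Assumption: stdout is a JSON list with one object per result row."""
    return int(json.loads(stdout)[0]["row_count"])


# Hypothetical names: replace them with a dataset and table you granted.
print(shlex.join(count_command("example-project", "sales", "orders")))
```

The command runs with your own Google credentials, so it confirms the number, not the service account's access.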

## Allow the connection through a VPC Service Controls perimeter

If the Google Cloud project that holds your BigQuery data is inside a [VPC Service Controls](https://cloud.google.com/vpc-service-controls/docs/overview) perimeter, Claude's queries fail with `Request is prohibited by organization's policy` and a `vpcServiceControlsUniqueIdentifier` in the error details. To let them through, add an ingress rule that admits the [service account you created for Claude](#create-the-credential-in-google-cloud).

If you allowlist [Anthropic's published egress IP range](/docs/claude-tag/admins/network-requirements) in an access level, Claude's queries still fail, because they reach your perimeter from inside Google Cloud rather than from that range. The source your perimeter sees is a Google Cloud project that Anthropic owns and can change without notice, so don't admit that project by its number.

Add an [ingress rule](https://cloud.google.com/vpc-service-controls/docs/ingress-egress-rules) to the perimeter with these settings:

* For the identity, admit the service account you created for Claude.
* For the source, allow any source (an access level of `*`).
* For the target, allow the BigQuery API (`bigquery.googleapis.com`) on the project inside the perimeter.
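
These three settings can be sketched as an ingress policy. The sketch follows Google's ingress rule fields and assumes you want to allow all BigQuery methods; the service account email and project number are hypothetical. The number is your own project's, the one inside the perimeter.

```python
import json


def ingress_rule(sa_email: str, project_number: str) -> dict:
    """Hypothetical helper: build one VPC Service Controls ingress rule."""
    return {
        "ingressFrom": {
            # Identity: only the service account created for Claude.
            "identities": [f"serviceAccount:{sa_email}"],
            # Source: any, because the source project can change without notice.
            "sources": [{"accessLevel": "*"}],
        },
        "ingressTo": {
            # Target service: BigQuery only. Assumption: all methods are allowed.
            "operations": [{
                "serviceName": "bigquery.googleapis.com",
                "methodSelectors": [{"method": "*"}],
            }],
            # Target resource: your project, identified by number rather than ID.
            "resources": [f"projects/{project_number}"],
        },
    }


# Hypothetical values: replace them with your own.
rule = ingress_rule(
    "claude-tag-bigquery@example-project.iam.gserviceaccount.com", "123456789012"
)
print(json.dumps([rule], indent=2))
```

If you apply the rule with `gcloud access-context-manager perimeters update` and its `--set-ingress-policies` flag, include the perimeter's existing ingress rules in the same file, because that flag replaces the whole list.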

To confirm the rule works, ask Claude to rerun the query that failed. It now returns results instead of the policy error.

### What the VPC Service Controls ingress rule allows

The ingress rule lets requests authenticated as the service account you created for Claude cross the perimeter, and only to reach BigQuery in the project the rule names. It doesn't give the service account access to any data. The [dataset roles you granted](#grant-access-to-specific-datasets) still decide which datasets Claude can read, so keep those grants narrow.

With this rule in place, the perimeter doesn't stop a leaked key for this service account, because a request authenticated with any of the account's valid keys passes the rule from any source. [Agent Proxy](/docs/claude-tag/concepts/agent-identity#agent-proxy) holds the key you uploaded, and Claude never sees it. To limit the risk of a leak, delete the key file that Google Cloud downloaded to your machine once the connection works, and don't create more keys for the service account.
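
That cleanup can be sketched as two steps: note the uploaded key's ID before deleting the local file, then compare it with the account's user-managed keys. The sketch assumes the `gcloud` CLI and that each listed key's `name` ends in its key ID; the email address and helper names are hypothetical.

```python
import json
import shlex
from pathlib import Path


def retire_local_key(path: Path) -> str:
    """Hypothetical helper: delete the local key file and return its key ID."""
    key_id = json.loads(path.read_text())["private_key_id"]
    path.unlink()  # Removes only the local copy; the key stays valid in Google Cloud.
    return key_id


def list_keys_command(sa_email: str) -> list[str]:
    """Return a gcloud command that lists the account's user-managed keys as JSON."""
    return ["gcloud", "iam", "service-accounts", "keys", "list",
            f"--iam-account={sa_email}", "--managed-by=user", "--format=json"]


def unexpected_keys(listing: str, expected_id: str) -> list[str]:
    """Assumption: each entry's "name" ends in "/keys/<key ID>"."""
    key_ids = [entry["name"].rsplit("/", 1)[-1] for entry in json.loads(listing)]
    return [key_id for key_id in key_ids if key_id != expected_id]


# Hypothetical service account email: replace it with your own.
print(shlex.join(list_keys_command(
    "claude-tag-bigquery@example-project.iam.gserviceaccount.com"
)))
```

Any ID that `unexpected_keys` returns is an extra key that, while valid, also passes the ingress rule.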

## Related resources

* [What this connection adds](/docs/claude-tag/users/use-cases/answer-data-questions): warehouse questions answered with charts in the thread
* [Give Claude access](/docs/claude-tag/admins/add-connections): the full credential-type and allowed-hosts reference