# Connect a service that isn't in the list
Source: https://claude.com/docs/claude-tag/admins/connections/custom

Connect a tool that isn't in Claude Tag's connector list. Covers credential types, what each form field means, and how to add a custom MCP server.

For a service that isn't in the **Add a connector** list, add a custom connector. This works for any service with an HTTP API. The [BigQuery](/docs/claude-tag/admins/connections/bigquery) guide is a worked example.

To open the form, go to [**Organization settings > Claude Tag**](https://claude.ai/admin-settings/claude-tag). Under **Claude's access**, select the **Claude's connectors** tab, click **Add**, and select **Custom connector** at the bottom of the list. If the host isn't on the **Claude's connectors** tab yet, the connector is on in every workspace and channel as soon as you save it. If the host is already listed under **Custom hosts**, the new credential stays off everywhere until you choose where it applies. For narrower reach:

* **Some channels**: [restrict it on its page](/docs/claude-tag/admins/add-connections#restrict-a-connector-to-some-channels).
* **One workspace or channel**: on that place's page, click **Add** under **Claude's access**, select **Connector**, select **Custom connector** under **Connect new** on the **Connectors** tab, and click **Continue**. See [Connect a service for one workspace or channel](/docs/claude-tag/admins/add-connections#connect-a-service-for-one-workspace-or-channel).
* **The places a bundle applies**: add it to the [bundle](/docs/claude-tag/admins/add-connections#create-a-bundle). Open the bundle's page, and under **What's in it** click **Add**, choose **Connector**, and select **Custom connector**.

## Add a custom HTTP API

### What you need from the service

* A service-account credential (an API key, token, or OAuth client), not your personal login
* The API host (for example `api.example.com`)
* How the API authenticates (which header or flow it expects)

See [Create a dedicated account per service](/docs/claude-tag/admins/add-connections#create-a-dedicated-account-per-service) for the service-account patterns.

### Fill out the custom connector form

| Field | What to enter |
| :- | :- |
| **Name** | A label for this connector (for example "Internal billing API") |
| **Credential type** | Pick the type that matches how the API authenticates; see [Credential types](#credential-types) |
| **Allowed websites** | The API's host (for example `api.example.com`). A wildcard is allowed as the leftmost label. You can't enter `*` alone here; a credential is always limited to specific hosts (see [Allow all hosts](/docs/claude-tag/admins/add-connections#allow-all-hosts)). The credential is sent only to hosts you list here. |
| **Path prefixes** (optional) | Restrict the credential to specific URL paths under the host. Required for `api.atlassian.com`; see [Connect a token with scopes through the Atlassian gateway](/docs/claude-tag/admins/connections/atlassian#connect-a-token-with-scopes-through-the-atlassian-gateway). For the MCP Connector type, shown only when the provider you pick doesn't set its own hosts and paths. |
| **Custom headers** | Any extra headers the API requires beyond the credential. Shown only for the Bearer credential type. |

After saving, if the credential has an allow rule, you can narrow it by HTTP method and path. On the connector's page, select **Edit** in the credential's row menu to open the **Edit connection** dialog; see [Restrict by path or method](/docs/claude-tag/admins/add-connections#restrict-by-path-or-method).

To narrow a credential before any channel can use it, add the connector to a new [bundle](/docs/claude-tag/admins/add-connections#create-a-bundle), select **Edit** from the menu on its row under **What's in it**, and add the bundle's places last.
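
The host, path, and method limits work together to decide whether a request carries the credential. The sketch below models that decision so you can reason about a rule before saving it; it isn't Agent Proxy's code. The function names and the example rule are hypothetical. A wildcard such as `*.example.com` covers every host under `example.com` at any depth, but not `example.com` itself, and path prefixes are plain string prefixes.

```python
from urllib.parse import urlsplit


def host_matches(pattern: str, host: str) -> bool:
    """Match a host against one Allowed websites entry (hypothetical helper)."""
    pattern, host = pattern.lower(), host.lower()
    if pattern == "*":
        raise ValueError("a credential must be limited to specific hosts")
    if pattern.startswith("*."):
        # The wildcard covers hosts under the domain at any depth, but not the domain itself.
        return host.endswith(pattern[1:])
    return host == pattern


def credential_applies(method, url, hosts, path_prefixes=(), methods=()) -> bool:
    """Return True if the request passes the host, path, and method limits."""
    parts = urlsplit(url)
    if not any(host_matches(p, parts.hostname or "") for p in hosts):
        return False
    # Prefixes compare as plain strings; no prefixes means any path.
    if path_prefixes and not parts.path.startswith(tuple(path_prefixes)):
        return False
    # No listed methods means any method is allowed.
    return not methods or method.upper() in methods


# Hypothetical read-only rule for a billing API.
rule = {
    "hosts": ["api.example.com"],
    "path_prefixes": ["/v1/invoices"],
    "methods": {"GET"},
}
print(credential_applies("GET", "https://api.example.com/v1/invoices/42", **rule))     # True
print(credential_applies("DELETE", "https://api.example.com/v1/invoices/42", **rule))  # False
print(credential_applies("GET", "https://other.example.com/v1/invoices", **rule))      # False
```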

### Credential types

| Type | Use for |
| :- | :- |
| **Bearer** | An API key or token sent as `Authorization: Bearer <token>`. Most SaaS REST APIs. |
| **Basic** | HTTP Basic authentication (`Authorization: Basic <base64(user:password)>`) |
| **Body parameter** | A token the API expects in the request body or query string instead of a header |
| **AWS SigV4** | AWS service APIs on `amazonaws.com` endpoints that require Signature Version 4 signing |
| **GCP access token (with Service Account Key)** | Google Cloud APIs; the proxy exchanges the SA key for an access token. If the connector covers Cloud Storage, [signed URLs and downloads of large Go modules can fail](/docs/claude-tag/admins/federated-access/limits#cloud-storage-requests-and-tools). |
| **GCP IAP (with Service Account Key)** | Google Cloud services behind Identity-Aware Proxy |
| **OAuth 2.0 JWT bearer** | APIs that accept a JWT signed with your private key in exchange for an access token (DocuSign, for example) |
| **OAuth 2.0 client credentials** | Machine-to-machine OAuth with a client ID and secret |
| **MCP Connector** | OAuth sign-in to one of the providers in the picker or to a [remote MCP connector](/docs/connectors/custom/add-unlisted) your organization has added on claude.ai. Sign in once as an admin; the agent acts as that account. For a remote MCP connector, you can send [fixed headers](#connect-an-mcp-server-with-a-sign-in-or-fixed-headers) instead of signing in. The **MCP Connector** type can't connect other OAuth APIs. |

> [!NOTE]
>
> The **MCP Connector** type connects Claude to a connector from your organization's connector library. If you register a new connector from this form with **Add custom connector…**, that connector is added to the library on the **Connectors** page at [`claude.ai/admin-settings/connectors`](https://claude.ai/admin-settings/connectors), not only to Claude Tag. Removing the Claude Tag connector later leaves the library entry in place.

For GitHub repositories, use the Claude GitHub App at [Configure GitHub access](/docs/claude-tag/admins/configure-github) rather than a credential from this table.

If you're unsure which type, check the service's API authentication docs for which header or flow it expects.
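
To compare those docs against the table, it helps to see what the first three types look like in a request. This minimal sketch builds each form; the helper names, the example values, and the `api_key` parameter name are hypothetical, so use the parameter name your API documents.

```python
import base64
from urllib.parse import urlencode


def bearer_header(token: str) -> dict:
    """Bearer: the token goes in the Authorization header as-is."""
    return {"Authorization": f"Bearer {token}"}


def basic_header(user: str, password: str) -> dict:
    """Basic: user:password is base64-encoded into the Authorization header."""
    encoded = base64.b64encode(f"{user}:{password}".encode("utf-8")).decode("ascii")
    return {"Authorization": f"Basic {encoded}"}


def url_with_token(url: str, token: str, param: str = "api_key") -> str:
    """Body parameter, query string case: the token travels in the URL."""
    # "api_key" is a hypothetical name; assumes the URL has no query string yet.
    return f"{url}?{urlencode({param: token})}"


print(bearer_header("example-token"))
# {'Authorization': 'Bearer example-token'}
print(basic_header("user", "password"))
# {'Authorization': 'Basic dXNlcjpwYXNzd29yZA=='}
print(url_with_token("https://api.example.com/health", "example-token"))
# https://api.example.com/health?api_key=example-token
```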

### AWS SigV4

Use the **AWS SigV4** credential type for AWS service APIs such as S3, Lambda, and DynamoDB. Agent Proxy reads the AWS service and signing region from the hostname and signs each outbound request with the stored credential as it leaves the sandbox, so neither the model nor the sandbox holds the keys.

Agent Proxy signs requests to hostnames in these forms:

* `service.region.amazonaws.com`
* S3 virtual-hosted-style endpoints, for example `my-bucket.s3.us-east-1.amazonaws.com`
* Service hostnames with extra parts before the service name, as long as the region is the last part before `amazonaws.com`, for example the Amazon ECR API host `api.ecr.us-east-1.amazonaws.com` or the host of an API Gateway invoke URL, `abc123.execute-api.us-east-1.amazonaws.com`
* Hosts with no region for S3 and for a fixed set of services that includes IAM, STS, Route 53, CloudFront, and Organizations, for example `iam.amazonaws.com` or `sts.amazonaws.com`

Requests to other hostnames fail before reaching AWS. Agent Proxy can't sign a request to a hostname with no region for any other service, such as `ec2.amazonaws.com`, or to a hostname with the region before the service name, such as an OpenSearch domain endpoint (`my-domain.us-east-1.es.amazonaws.com`). It also can't sign requests to an API Gateway custom domain or to a non-AWS API that uses Signature Version 4.
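
The hostname rules above can be approximated as a quick check to run on a host before you add it. This is a sketch, not Agent Proxy's parser: the function name is hypothetical, the region pattern is an assumption, and the regionless set holds only the services named on this page, with their hostname labels assumed.

```python
import re
from typing import Optional, Tuple

# Assumption: region names look like us-east-1 or us-gov-west-1.
REGION = re.compile(r"[a-z]{2}(-[a-z]+)+-\d+")
# Only the services named above (labels assumed); the real set may be larger.
REGIONLESS = {"s3", "iam", "sts", "route53", "cloudfront", "organizations"}
SUFFIX = ".amazonaws.com"


def parse_aws_host(host: str) -> Optional[Tuple[str, Optional[str]]]:
    """Return (service, region) for a signable host, or None otherwise."""
    if not host.endswith(SUFFIX):
        return None  # custom domains and non-AWS APIs
    labels = host[: -len(SUFFIX)].split(".")
    if len(labels) >= 2 and REGION.fullmatch(labels[-1]):
        # The region is last, so the service is the label right before it.
        return labels[-2], labels[-1]
    if labels[-1] in REGIONLESS:
        return labels[-1], None
    return None


print(parse_aws_host("my-bucket.s3.us-east-1.amazonaws.com"))  # ('s3', 'us-east-1')
print(parse_aws_host("api.ecr.us-east-1.amazonaws.com"))       # ('ecr', 'us-east-1')
print(parse_aws_host("iam.amazonaws.com"))                     # ('iam', None)
print(parse_aws_host("ec2.amazonaws.com"))                     # None
print(parse_aws_host("my-domain.us-east-1.es.amazonaws.com"))  # None
```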

| Field | Value |
| :- | :- |
| Access key ID | The IAM user or role access key, for example `AKIAIOSFODNN7EXAMPLE` |
| Secret access key | The matching secret access key |
| Session token | Optional. Only needed for temporary credentials from AWS STS. |
| Allowed websites | The AWS service endpoint host, for example `s3.us-east-1.amazonaws.com` or `lambda.us-east-1.amazonaws.com` |

Use long-lived credentials from a dedicated IAM user where you can. Temporary STS credentials work but expire on their own schedule, and the connector stops working when they do; you re-enter all three values to rotate.

Claude can call the endpoint with `curl`, an AWS SDK, or the AWS CLI. The sandbox holds no real AWS credentials, so a CLI or SDK signs the request with placeholder values; Agent Proxy strips that signature and re-signs with the stored credential before the request leaves for AWS. If a request comes back with HTTP 502 and a reason that begins `injection failed ("<connection name>")`, Agent Proxy couldn't sign it. The troubleshooting entry [An AWS request fails after a successful sign-in](/docs/claude-tag/admins/federated-access/troubleshooting#an-aws-request-fails-after-a-successful-sign-in) lists each cause the reason text names and its fix; the causes and fixes are the same for a connector that stores an access key.
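
As a rough picture of the SDK case, the sketch below calls Lambda from the sandbox with `boto3`. It assumes `boto3` is installed and that `lambda.us-east-1.amazonaws.com` is in **Allowed websites**. The helper names and placeholder strings are hypothetical.

```python
def placeholder_client_kwargs(region: str) -> dict:
    """Arguments that let the SDK sign locally with throwaway values."""
    return {
        # The region sets the hostname, which must match Allowed websites.
        "region_name": region,
        # Hypothetical placeholders: Agent Proxy replaces the signature they produce.
        "aws_access_key_id": "placeholder",
        "aws_secret_access_key": "placeholder",
    }


def list_one_function(region: str = "us-east-1") -> list:
    """Make a small read against the Lambda API."""
    import boto3  # third-party; assumed to be installed in the sandbox

    client = boto3.client("lambda", **placeholder_client_kwargs(region))
    return client.list_functions(MaxItems=1)["Functions"]
```

Outside the sandbox, `list_one_function()` fails with an AWS authentication error, because nothing re-signs the request with a real key.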

The limits on [Amazon ECR and AWS CodeArtifact](/docs/claude-tag/admins/federated-access/limits#aws-requests-and-tools) and on [object names](/docs/claude-tag/admins/federated-access/limits#object-names-that-agent-proxy-changes) also apply to a stored access key.

#### When AWS returns `SignatureDoesNotMatch`

A `SignatureDoesNotMatch` response from AWS means the request AWS received doesn't match the one Agent Proxy signed.

| Check | What to do |
| :- | :- |
| The access key ID and secret access key belong to the same IAM identity | Re-enter the access key ID, secret access key, and session token together. The form is write-only, so a partial update can leave them mismatched. |
| No proxy or gateway of your own sits between Anthropic and AWS | A second proxy that adds, strips, or reorders headers, or that re-signs the request, invalidates the signature Agent Proxy attached. Point **Allowed websites** at the AWS endpoint directly. |

A dropped or expired session token is a different failure: AWS rejects the request with a token error such as `InvalidClientTokenId`, not `SignatureDoesNotMatch`. To fix it, enter fresh values in all three fields.
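
Both checks in the table follow from how Signature Version 4 works: the signature depends on the secret key and on the signed headers, and AWS recomputes it from the request it receives. This sketch of the standard calculation handles only a `GET` with no query string and no body; the function name, keys, hosts, and timestamp are hypothetical.

```python
import hashlib
import hmac


def _hmac(key: bytes, message: str) -> bytes:
    return hmac.new(key, message.encode("utf-8"), hashlib.sha256).digest()


def sigv4_signature(secret_key, region, service, headers, path="/") -> str:
    """Compute the SigV4 signature of a GET with no query string and no body."""
    signed = {name.lower(): value.strip() for name, value in headers.items()}
    names = sorted(signed)
    canonical_request = "\n".join([
        "GET",
        path,  # assumed to be URI-encoded already
        "",    # empty query string
        "".join(f"{name}:{signed[name]}\n" for name in names),
        ";".join(names),
        hashlib.sha256(b"").hexdigest(),  # hash of the empty body
    ])
    amz_date = signed["x-amz-date"]
    date = amz_date[:8]
    string_to_sign = "\n".join([
        "AWS4-HMAC-SHA256",
        amz_date,
        f"{date}/{region}/{service}/aws4_request",
        hashlib.sha256(canonical_request.encode("utf-8")).hexdigest(),
    ])
    # Derive the signing key from the secret, date, region, and service.
    key = _hmac(f"AWS4{secret_key}".encode("utf-8"), date)
    for part in (region, service, "aws4_request"):
        key = _hmac(key, part)
    return _hmac(key, string_to_sign).hex()


# Hypothetical values for illustration.
headers = {"Host": "lambda.us-east-1.amazonaws.com", "X-Amz-Date": "20250101T000000Z"}
sent = sigv4_signature("secret-a", "us-east-1", "lambda", headers)

# A secret that belongs to another access key gives a different signature.
wrong_secret = sigv4_signature("secret-b", "us-east-1", "lambda", headers)
# So does a gateway that rewrites a signed header.
rewritten = sigv4_signature(
    "secret-a", "us-east-1", "lambda", {**headers, "Host": "gateway.example.com"}
)
print(sent == wrong_secret, sent == rewritten)  # False False
```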

### OAuth 2.0 JWT bearer

Use the **OAuth 2.0 JWT bearer** credential type for APIs that exchange a JWT signed with your private key for an access token. The [Salesforce guide](/docs/claude-tag/admins/connections/salesforce) is a worked example.
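
To recognize this flow in a service's docs, it can help to see the token request it describes. The sketch below builds the form body for the standard JWT bearer grant (RFC 7523); it isn't the connector's code. The function names, claim values, three-minute lifetime, and `RS256` algorithm are assumptions, and the signer is passed in because the standard library has no RSA signing.

```python
import base64
import json
import time
from typing import Callable
from urllib.parse import urlencode


def b64url(data: bytes) -> str:
    """Base64url without padding, as JWTs require."""
    return base64.urlsafe_b64encode(data).rstrip(b"=").decode("ascii")


def jwt_bearer_form(issuer: str, subject: str, audience: str,
                    sign: Callable[[bytes], bytes]) -> str:
    """Build the form body POSTed to the token endpoint."""
    header = {"alg": "RS256", "typ": "JWT"}  # assumption: RS256
    claims = {
        "iss": issuer,
        "sub": subject,
        "aud": audience,
        "exp": int(time.time()) + 180,  # assumption: three-minute lifetime
    }
    signing_input = ".".join(
        b64url(json.dumps(part).encode("utf-8")) for part in (header, claims)
    )
    signature = b64url(sign(signing_input.encode("ascii")))
    return urlencode({
        "grant_type": "urn:ietf:params:oauth:grant-type:jwt-bearer",
        "assertion": f"{signing_input}.{signature}",
    })


# Stand-in signer for illustration only; a real one signs with the RSA private key.
form = jwt_bearer_form(
    "example-client-id", "service-account", "https://auth.example.com",
    sign=lambda data: b"not-a-real-signature",
)
print(form)
```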

The **Private key (PEM)** field takes a PEM-encoded RSA private key without a passphrase, in the format that begins with `-----BEGIN PRIVATE KEY-----` or `-----BEGIN RSA PRIVATE KEY-----`. Identity providers such as Okta export the key as a JWK (a JSON object) by default; convert a JWK to PEM before pasting it. The form doesn't check the key's format as you enter it, so a key in the wrong format fails only when you save.
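
One way to convert the key with no extra packages is to write the JWK's numbers out as a PKCS #1 structure, which gives the `-----BEGIN RSA PRIVATE KEY-----` format. This minimal sketch assumes a two-prime RSA JWK that includes all eight private-key members (`n`, `e`, `d`, `p`, `q`, `dp`, `dq`, `qi`); the function names are hypothetical.

```python
import base64
import json
import sys


def b64url_int(value: str) -> int:
    """Decode an unpadded base64url string into a big-endian integer."""
    padded = value + "=" * (-len(value) % 4)
    return int.from_bytes(base64.urlsafe_b64decode(padded), "big")


def der(tag: int, body: bytes) -> bytes:
    """Wrap bytes in a DER tag and length."""
    if len(body) < 0x80:
        length = bytes([len(body)])
    else:
        size = len(body).to_bytes((len(body).bit_length() + 7) // 8, "big")
        length = bytes([0x80 | len(size)]) + size
    return bytes([tag]) + length + body


def der_int(value: int) -> bytes:
    """Encode a non-negative INTEGER, with a leading zero byte if the top bit is set."""
    return der(0x02, value.to_bytes(value.bit_length() // 8 + 1, "big"))


def jwk_to_pem(jwk: dict) -> str:
    """Convert an RSA private JWK to a PKCS #1 PEM string."""
    if jwk.get("kty") != "RSA":
        raise ValueError("not an RSA key")
    # Assumption: all eight members are present. The order follows RSAPrivateKey.
    members = ("n", "e", "d", "p", "q", "dp", "dq", "qi")
    numbers = [0] + [b64url_int(jwk[name]) for name in members]  # 0 is the version
    encoded = base64.b64encode(der(0x30, b"".join(map(der_int, numbers)))).decode("ascii")
    lines = [encoded[i:i + 64] for i in range(0, len(encoded), 64)]
    return "\n".join(
        ["-----BEGIN RSA PRIVATE KEY-----", *lines, "-----END RSA PRIVATE KEY-----", ""]
    )


if __name__ == "__main__" and len(sys.argv) == 2:
    with open(sys.argv[1], encoding="utf-8") as jwk_file:
        print(jwk_to_pem(json.load(jwk_file)), end="")
```

Save it under a name such as `jwk_to_pem.py` and run `python jwk_to_pem.py key.jwk.json` (both file names are examples) on a machine you trust, since the output is the unencrypted private key.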

### When saving fails with "Failed to create egress credential"

Saving the custom connector form can fail with the error "Failed to create egress credential. Check your inputs and try again." The message doesn't name the cause. Start by checking these values, then save again:

* **Allowed websites**: check each host you entered against the host rules in [Set allowed websites](/docs/claude-tag/admins/add-connections#set-allowed-websites).
* **The OAuth 2.0 JWT bearer private key**: the **Private key (PEM)** field for that credential type takes a PEM-encoded RSA private key without a passphrase. A JWK (a JSON object) pasted as-is, a PEM-encoded key that isn't RSA, and a key with a passphrase all fail when you save.
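
Because the message doesn't name the cause, a local check can tell you which of those three key problems you have. This sketch looks only at the key's outer format and doesn't prove the key is valid; the function name and messages are hypothetical.

```python
import base64
from typing import Optional

# DER encoding of the rsaEncryption object identifier, 1.2.840.113549.1.1.1.
RSA_OID = bytes.fromhex("06092a864886f70d010101")


def key_problem(text: str) -> Optional[str]:
    """Return a likely reason the key would fail, or None if its format looks right."""
    text = text.strip()
    if text.startswith("{"):
        return "JWK: convert it to PEM"
    # PKCS #8 and PKCS #1 mark a passphrase in different ways.
    if text.startswith("-----BEGIN ENCRYPTED") or "Proc-Type: 4,ENCRYPTED" in text:
        return "has a passphrase"
    if text.startswith("-----BEGIN RSA PRIVATE KEY-----"):
        return None
    if text.startswith("-----BEGIN PRIVATE KEY-----"):
        # This header is used for any algorithm, so look for the RSA identifier.
        body = "".join(
            line for line in text.splitlines() if not line.startswith("-----")
        )
        return None if RSA_OID in base64.b64decode(body)[:32] else "not an RSA key"
    return "not a PEM-encoded RSA private key"


print(key_problem('{"kty": "RSA"}'))                         # JWK: convert it to PEM
print(key_problem("-----BEGIN ENCRYPTED PRIVATE KEY-----"))  # has a passphrase
print(key_problem("-----BEGIN EC PRIVATE KEY-----"))         # not a PEM-encoded RSA private key
```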

## Add a custom MCP server

The server must be a remote endpoint that Claude can reach at a URL over the internet. An MCP server that runs on a person's machine over stdio, including one packaged as a [desktop extension](/docs/connectors/custom/add-unlisted#install-a-local-connector-in-the-desktop-app), can't be connected, because [sessions](/docs/claude-tag/concepts/glossary#session) run in a cloud sandbox that Anthropic hosts, not on anyone's machine. Host the server as a remote endpoint first.

Choose how Claude authenticates to the server:

* **Sign in**: an admin signs in to the server once, and Claude acts as that account
* **Fixed headers**: Claude sends an API key or token in a request header, and nobody signs in
* **Plugin and credential**: a plugin declares the server, and a custom connector holds a credential of another type, such as **OAuth 2.0 client credentials**

### Connect an MCP server with a sign-in or fixed headers

The **MCP Connector** credential type connects the server without a plugin. Adding a server from the **Claude's connectors** tab turns it on in every workspace and channel unless its host is already listed there. For narrower reach, [add it to a new bundle](/docs/claude-tag/admins/add-connections#create-a-bundle) or [connect it for one workspace or channel](/docs/claude-tag/admins/add-connections#connect-a-service-for-one-workspace-or-channel). To connect the server:

**1. Choose the server**

Go to [**Organization settings > Claude Tag**](https://claude.ai/admin-settings/claude-tag). Under **Claude's access**, select the **Claude's connectors** tab and click **Add**.

* **If the server is in the list with a Custom badge**: select it. Your organization has already added it on claude.ai.
* **If it isn't**: select **Custom connector** and set **Credential type** to **MCP Connector**. Choose the server if the picker lists it. Otherwise, select **Add custom connector…**, enter the server's URL, and click **Verify connector**. This also adds the server to your organization's **Connectors** page. If **Register anyway** appears, check the URL before you click it.

If you don't see **Add custom connector…**, ask an Owner to [add the server for your organization](/docs/connectors/custom/add-unlisted#add-the-connector-for-the-organization).

**2. Sign in or enter the headers**

* **To sign in**: on the **Sign in** tab, click the sign-in button and sign in with an account made for Claude, such as a service account. The account needs access to the MCP server, not to Claude. Finish the sign-in in the browser where you started it.
* **To use fixed headers**: select **Fixed headers** and enter the header, using a key or token from an account made for Claude. If Claude detects that the server needs no sign-in, the tab is called **No sign-in**, and the header goes under **Additional headers (optional)**. For a bearer token, enter `Authorization` as the header name, `Bearer` as the prefix, and the token itself in the last field. Click **Connect**.

Claude can use the server's tools in new threads wherever the connector applies. If you used fixed headers and the key or token expires, replace the value yourself.
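
To confirm that a key or token works before you enter or replace it, you can send the server the same header yourself. This sketch builds an MCP `initialize` request; it assumes the server uses the Streamable HTTP transport and that the prefix and token are joined by one space. The function name, URL path, client name, and protocol version are examples.

```python
import json
from urllib.request import Request


def initialize_request(url: str, name: str, prefix: str, token: str) -> Request:
    """Build an MCP initialize call that carries one fixed header."""
    message = {
        "jsonrpc": "2.0",
        "id": 1,
        "method": "initialize",
        "params": {
            "protocolVersion": "2025-06-18",  # example; use one the server supports
            "capabilities": {},
            "clientInfo": {"name": "header-check", "version": "0.1"},  # hypothetical
        },
    }
    headers = {
        "Content-Type": "application/json",
        "Accept": "application/json, text/event-stream",
        # Assumption: prefix and token are joined by a single space.
        name: f"{prefix} {token}" if prefix else token,
    }
    return Request(url, data=json.dumps(message).encode("utf-8"),
                   headers=headers, method="POST")


request = initialize_request(
    "https://your-mcp-host.example.com/mcp", "Authorization", "Bearer", "example-token"
)
print(request.get_header("Authorization"))  # Bearer example-token
```

Send it with `urllib.request.urlopen(request)`. An HTTP 401 or 403 error points at the key or token rather than at the connector.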

### Connect an MCP server with a plugin and a credential

Use a plugin when the server needs a credential type other than a sign-in or fixed headers. To connect the server with a plugin:

**1. Add a plugin that declares the MCP server**

Add a plugin whose `.mcp.json` points at the server URL, from your organization's library or your [skills repository](/docs/claude-tag/admins/skills-repo), wherever the server should be available; see [Attach plugins](/docs/claude-tag/admins/add-connections#attach-plugins). The plugin tells Claude the server exists and how to call it.
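
As a minimal sketch, the script below prints the contents of such a file. It assumes the common `.mcp.json` layout for a remote HTTP server (`mcpServers`, `type`, `url`), so check it against the plugin docs; the server name and URL path are hypothetical.

```python
import json
from urllib.parse import urlsplit

# Hypothetical server name and URL path.
SERVER_NAME = "internal-tools"
SERVER_URL = "https://your-mcp-host.example.com/mcp"

# Assumed layout. No key or token goes here; the custom connector holds it.
config = {"mcpServers": {SERVER_NAME: {"type": "http", "url": SERVER_URL}}}

print(json.dumps(config, indent=2))  # save this output as the plugin's .mcp.json
print(urlsplit(SERVER_URL).hostname)  # your-mcp-host.example.com
```

The last line prints the host the credential has to cover.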

**2. Add a credential for the server's host**

Wherever the plugin applies, add a custom connector for the MCP server's host (for example, **OAuth 2.0 client credentials** with **Allowed websites** set to `your-mcp-host.example.com`). This lets the call leave the sandbox with the credential attached.
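
If you use client credentials, you can check the client ID and secret against your authorization server before saving them. This sketch builds the standard token request (RFC 6749, section 4.4); the function name, token URL, and values are hypothetical, and it assumes the server accepts the client ID and secret through HTTP Basic authentication.

```python
import base64
from urllib.parse import quote_plus, urlencode
from urllib.request import Request


def client_credentials_request(token_url: str, client_id: str, secret: str) -> Request:
    """Build the POST that trades a client ID and secret for an access token."""
    # Assumption: Basic auth. Each value is form-encoded before base64, per RFC 6749.
    pair = f"{quote_plus(client_id)}:{quote_plus(secret)}"
    headers = {
        "Authorization": "Basic " + base64.b64encode(pair.encode("ascii")).decode("ascii"),
        "Content-Type": "application/x-www-form-urlencoded",
    }
    body = urlencode({"grant_type": "client_credentials"}).encode("ascii")
    return Request(token_url, data=body, headers=headers, method="POST")


# Hypothetical token URL and values.
request = client_credentials_request(
    "https://auth.example.com/oauth/token", "example-client-id", "example-secret"
)
print(request.data)  # b'grant_type=client_credentials'
```

Send it with `urllib.request.urlopen(request)`; a JSON response with an `access_token` field means the pair is valid.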

The plugin's `.mcp.json` is loaded because it's part of an attached plugin; an `.mcp.json` checked into a repository Claude clones is not loaded.

## Verify the custom connector

In a channel where the connector applies, in a new thread, ask Claude to make a small read against the API:

```text
@Claude can you reach api.example.com? Try a GET on /health.
```

Check the service's own audit log to confirm the call landed under your service account. New threads pick up the connector automatically.

If Claude reports that it can't use the credential, open the connector from the **Claude's connectors** tab, where custom connectors are listed under **Custom hosts**. In its **Access from** table, **Not enabled** means no allow rule sends the credential yet; click **Enable** and confirm.

A credential a teammate submitted through a setup link waits on the **Requests** tab of [**Notifications** or **Home**](https://claude.ai/admin-settings/notifications?tab=requests) in admin settings as **Approval needed**; click **Review**, then **Approve**. See [Verify the connector saved](/docs/claude-tag/admins/add-connections#verify-the-connector-saved).

## Related resources

* [Give Claude access](/docs/claude-tag/admins/add-connections): the full connector model
* [Allow a host without a credential](/docs/claude-tag/admins/add-connections#allow-a-host-without-a-credential): for public APIs that need no auth
* [Allow all hosts](/docs/claude-tag/admins/add-connections#allow-all-hosts): the egress option that lets Claude reach any public host through Agent Proxy without a credential