# Connect Datadog
Source: https://claude.com/docs/claude-tag/admins/connections/datadog

Connect Datadog to Claude Tag so it can query metrics, logs, and monitors. This page covers the dedicated account to create, the API key fields, and the URL to allow.

Connecting Datadog lets Claude query metrics, logs, and monitors during debugging in any channel where the connector is on. Claude connects with its own credential, not a person's.

Pair this connector with the Datadog plugin from Anthropic's plugin marketplace so Claude knows how to call the API. The connector calls Datadog's HTTP API; it isn't an MCP server or a member's personal claude.ai connector.

## Create the credential in Datadog

In Datadog, create an API key and an Application key under the same service account. The Application key carries the read scopes, so restrict it to read-only roles. The connect form doesn't require the Application key, but Claude needs it to read metrics, monitors, and dashboards.

Datadog's own guide for creating the credential is at [docs.datadoghq.com](https://docs.datadoghq.com/account_management/api-app-keys/).
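To check the two keys before you add the connector, you can call Datadog yourself. The following is a minimal sketch, assuming a US1 account and Datadog's `DD-API-KEY` and `DD-APPLICATION-KEY` headers. It uses `/api/v1/validate` to check the API key alone and `/api/v1/monitor` to check a read that needs both keys. The helper names and the `DD_API_KEY` and `DD_APP_KEY` environment variables are assumptions for this example.

```python
import os
import urllib.error
import urllib.request
from typing import Optional


def build_request(
    host: str, path: str, api_key: str, app_key: Optional[str] = None
) -> urllib.request.Request:
    """Hypothetical helper: build a GET request carrying the Datadog keys."""
    headers = {"Accept": "application/json", "DD-API-KEY": api_key}
    if app_key:
        # Reads such as listing monitors also need the Application key.
        headers["DD-APPLICATION-KEY"] = app_key
    return urllib.request.Request(f"https://{host}{path}", headers=headers, method="GET")


def status_of(request: urllib.request.Request) -> int:
    """Hypothetical helper: send the request and return its HTTP status code."""
    try:
        with urllib.request.urlopen(request, timeout=10) as response:
            return response.status
    except urllib.error.HTTPError as error:
        return error.code


# Assumption: the keys are in these environment variables. Nothing is sent if unset.
if __name__ == "__main__" and "DD_API_KEY" in os.environ:
    host = "api.datadoghq.com"  # Assumption: US1; use your own site's API host.
    api_key = os.environ["DD_API_KEY"]
    app_key = os.environ.get("DD_APP_KEY")
    print("API key:", status_of(build_request(host, "/api/v1/validate", api_key)))
    print("Monitors:", status_of(build_request(host, "/api/v1/monitor", api_key, app_key)))
```

If the first call succeeds and the second is rejected, the Application key or its roles are the likely cause.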

## Add the connector

Go to [**Organization settings > Claude Tag > Claude's connectors**](https://claude.ai/admin-settings/claude-tag?access=connectors), click **Add**, and select the Datadog entry for your Datadog account's site. Datadog has a separate API host per site, and a key works only against its own site's host.

| Entry | Site and API host |
| :- | :- |
| **Datadog** | US1, `api.datadoghq.com`, Datadog's default site |
| **Datadog (US3)** | US3, `api.us3.datadoghq.com` |
| **Datadog (US5)** | US5, `api.us5.datadoghq.com` |
| **Datadog (EU)** | EU, `api.datadoghq.eu` |
| **Datadog (AP1)** | AP1, `api.ap1.datadoghq.com` |
| **Datadog (AP2)** | AP2, `api.ap2.datadoghq.com` |
| **Datadog (US1-FED)** | US1-FED, `api.ddog-gov.com` |
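If you're not sure which entry to pick, the URL you use to open Datadog usually tells you. This sketch maps that URL to an entry in the table. It assumes the web host is the site's domain with an optional `app.` prefix (for example `app.datadoghq.eu` or `us3.datadoghq.com`); the `entry_for` helper is hypothetical.

```python
from typing import Optional
from urllib.parse import urlparse

# API host -> connector entry, copied from the table.
ENTRIES = {
    "api.datadoghq.com": "Datadog",
    "api.us3.datadoghq.com": "Datadog (US3)",
    "api.us5.datadoghq.com": "Datadog (US5)",
    "api.datadoghq.eu": "Datadog (EU)",
    "api.ap1.datadoghq.com": "Datadog (AP1)",
    "api.ap2.datadoghq.com": "Datadog (AP2)",
    "api.ddog-gov.com": "Datadog (US1-FED)",
}


def entry_for(web_url: str) -> Optional[str]:
    """Hypothetical helper: return the entry for a Datadog web URL, or None."""
    host = urlparse(web_url).hostname or ""
    # Assumption: the web host is the site domain, optionally prefixed with "app.".
    if host.startswith("app."):
        host = host[len("app."):]
    return ENTRIES.get(f"api.{host}")


print(entry_for("https://app.datadoghq.eu/dashboard/lists"))  # Datadog (EU)
print(entry_for("https://us3.datadoghq.com/"))  # Datadog (US3)
```

A custom subdomain doesn't match this pattern and returns `None`, so confirm the site with whoever administers your Datadog account.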

Every entry asks for the same fields in the connect form.

| Field | Value |
| :- | :- |
| Claude's API key | The API key from Datadog |
| Claude's application key | The Application key from Datadog. Optional in the form; add it so Claude can read metrics, monitors, and dashboards |
| Allowed websites | The entry's API host (preset) |

If the connect form offers to include the Datadog plugin, leave that box selected; otherwise add the plugin on the [**Skills and plugins**](https://claude.ai/admin-settings/claude-tag?access=plugins) tab.

The first credential you add for a service from the **Claude's connectors** tab is on in every workspace and channel as soon as you save it. To give it narrower reach, see [where a new connector applies](/docs/claude-tag/admins/add-connections#add-a-connection) before you save the connector. Click **Connect** to save the connector.

The connector is created with path prefixes that cover Datadog's read and query routes: metric, log, trace, and RUM queries, monitors, downtimes, dashboards, SLOs, notebooks, events, hosts, service definitions, and incident search. It doesn't cover Datadog's key, user, integration, or log-configuration management routes, so Claude can't call those through it.

To narrow the connector further, for example to `GET` only, or to allow another route, go to [**Organization settings > Claude Tag > Claude's connectors**](https://claude.ai/admin-settings/claude-tag?access=connectors), click your Datadog connector, open the menu on the credential's row in the **Access from** table, and click **Edit**. See [Restrict by path or method](/docs/claude-tag/admins/add-connections#restrict-by-path-or-method).

The Agent Proxy injects the credential at the network boundary, outside the sandbox. See [how Agent Proxy works](/docs/claude-tag/concepts/agent-identity#agent-proxy).
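As a conceptual sketch only, injection at the boundary means the proxy adds the credential to the request on the way out, outside the sandbox. The `inject` helper and the placeholder key values are for illustration, not Agent Proxy's implementation.

```python
from typing import Dict

# The credential is injected at the network boundary, outside the sandbox.
ALLOWED_HOST = "api.datadoghq.com"
CREDENTIAL = {
    "DD-API-KEY": "placeholder-api-key",
    "DD-APPLICATION-KEY": "placeholder-app-key",
}


def inject(host: str, headers: Dict[str, str]) -> Dict[str, str]:
    """Hypothetical proxy step: return outbound headers with the credential added."""
    if host != ALLOWED_HOST:
        # A credential is only sent to the hosts under Allowed websites.
        return dict(headers)
    # Build a new dict so the headers passed in stay unchanged.
    return {**headers, **CREDENTIAL}


# Both key headers must be present in the request; any value works.
sandbox_headers = {
    "Accept": "application/json",
    "DD-API-KEY": "placeholder",
    "DD-APPLICATION-KEY": "placeholder",
}
outbound_headers = inject("api.datadoghq.com", sandbox_headers)
print(CREDENTIAL["DD-API-KEY"] in sandbox_headers.values())  # False
print(CREDENTIAL["DD-API-KEY"] in outbound_headers.values())  # True
```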

## Verify the connection

Start a new thread in a channel where the connector is on and ask:

```text
@Claude what can you access from this channel?
```

Datadog appears in Claude's reply once the connector is live. New threads pick up the connector automatically; in an existing thread, ask Claude to use Datadog by name.

## Related resources

* [What this connection adds](/docs/claude-tag/users/use-cases/watch-monitors): the monitoring use cases
* [Give Claude access](/docs/claude-tag/admins/add-connections): the full credential-type and allowed-hosts reference