# Connect GitLab
Source: https://claude.com/docs/claude-tag/admins/connections/gitlab

Connect GitLab to Claude Tag so Claude can read code, manage issues, comment on merge requests, and check pipelines through the GitLab API. This page covers token permissions, self-managed hostnames, and how the connector differs from GitHub.

Connecting GitLab lets Claude read and search projects, manage issues, comment on merge requests, and check pipeline status, all through the GitLab REST API. The connector holds a single access token.

> [!TIP]
>
> This page is the credential field reference. The full setup walkthrough, including creating a dedicated GitLab service account for Claude and scoping its group access, is at [Configure GitLab access](/docs/claude-tag/admins/configure-gitlab).

If your plugin marketplace includes a GitLab plugin, pair it with this connector so Claude knows how to call the API. Add the plugin on the [**Skills and plugins**](https://claude.ai/admin-settings/claude-tag?access=plugins) tab. The connector works without it.

## Add the connector

**1. Create the token in GitLab**

A personal access token from a [dedicated service account](/docs/claude-tag/admins/configure-gitlab#create-a-dedicated-gitlab-account-for-claude) is recommended, so one identity covers every group you add it to. Project and group access tokens also work if you only need a single project or group. Grant the `api` scope for read and write, or `read_api` for read-only. The token starts with `glpat-`.

**2. Add the connector**

Go to [**Organization settings > Claude Tag > Claude's connectors**](https://claude.ai/admin-settings/claude-tag?access=connectors), click **Add**, select **GitLab**, and paste the token. For self-managed GitLab, switch to the form's **Advanced** tab and add your instance's hostname under **Allowed websites**.

The first credential you add for a service from the **Claude's connectors** tab is turned on in every workspace and channel as soon as you save it. To give it narrower reach, see [where a new connector applies](/docs/claude-tag/admins/add-connections#add-a-connection) before saving. Then click **Connect** to save the connector.

**You'll see:** GitLab listed on the **Claude's connectors** tab. In any channel where the connector is on, asking `@Claude what can you access from this channel?` in a new thread lists GitLab in the reply. New threads pick up the connector on their own; in an existing thread, ask Claude to use the service by name.

| Field | Value |
| :- | :- |
| Claude's personal access token | The token from GitLab, starting with `glpat-`. Project and group access tokens work here too. |
| Allowed websites | `gitlab.com` (preset). For self-managed GitLab, add your instance's hostname on the **Advanced** tab. |
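A minimal sketch of a local sanity check on these two values before you paste them into the form. The `connector_fields` helper and the `gitlab.example.com` host are hypothetical, and it assumes **Allowed websites** takes a bare hostname, as the `gitlab.com` preset does.

```python
from urllib.parse import urlsplit


def connector_fields(token: str, instance_url: str = "https://gitlab.com") -> dict:
    """Hypothetical helper: return the values for the two form fields."""
    token = token.strip()  # drop whitespace picked up when copying
    if not token.startswith("glpat-"):
        raise ValueError("expected a token starting with glpat-")

    # Assumption: the field wants only the hostname (no scheme, port, or path).
    host = urlsplit(instance_url).hostname
    if not host:
        raise ValueError("instance_url needs a scheme, such as https://")
    return {"token": token, "allowed_website": host}


# Placeholder token and host, for illustration only.
fields = connector_fields("glpat-EXAMPLE\n", "https://gitlab.example.com/acme/app")
print(fields["allowed_website"])  # gitlab.example.com
```

Administrators of a self-managed instance can change the token prefix, so adjust the prefix check if yours differs.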

GitLab's own guide to REST API authentication and access tokens is at [docs.gitlab.com](https://docs.gitlab.com/api/rest/authentication/).
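To confirm a token has the scope you meant to grant in step 1, you can ask GitLab to describe it. This is a minimal sketch, assuming your GitLab version offers the `personal_access_tokens/self` endpoint. The function names and the level labels are hypothetical.

```python
import json
from urllib.request import Request, urlopen


def self_request(host: str, token: str) -> Request:
    """Hypothetical helper: build the request that describes the calling token."""
    # Assumption: this endpoint is available on your GitLab version.
    return Request(
        f"https://{host}/api/v4/personal_access_tokens/self",
        headers={"PRIVATE-TOKEN": token},
    )


def access_level(scopes: list) -> str:
    """Hypothetical helper: map scopes to the two levels described in step 1."""
    if "api" in scopes:
        return "read-write"
    if "read_api" in scopes:
        return "read-only"
    return "insufficient"


def check_token(host: str, token: str) -> str:
    """Call GitLab and report the token's access level (needs network access)."""
    with urlopen(self_request(host, token), timeout=10) as response:
        return access_level(json.load(response)["scopes"])


print(access_level(["read_api"]))  # read-only
```

Run `check_token("gitlab.com", token)` from your own machine. A `read-only` token can read projects and pipelines, but creating issues or commenting on merge requests needs `api`.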

## How GitLab differs from GitHub

| | GitLab | GitHub |
| :- | :- | :- |
| Auth | A service account's personal access token | The Claude GitHub App, [installed separately](/docs/claude-tag/admins/configure-github) |
| Referencing a project in a thread | Give Claude the full project URL; it reads it through the API | Typing `owner/repo` in the message auto-attaches it |
| Self-managed | Your hostname under **Advanced > Allowed websites** | [GitHub Enterprise setup](/docs/claude-tag/admins/configure-github#github-enterprise) |
| Handing back changes | Issue updates and merge request comments, made through the API | [Draft pull requests](/docs/claude-tag/users/use-cases/work-with-github) authored by the Claude GitHub App |
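The GitLab column depends on turning a full project URL into API calls. This sketch shows one way that mapping could work, using GitLab's URL-encoded project path and its merge request notes endpoint. It illustrates the GitLab REST API rather than Claude's internals. The helper names and the `acme/platform/api` project are hypothetical, and it assumes GitLab is served from the root of its hostname.

```python
import json
from urllib.parse import quote, urlsplit
from urllib.request import Request


def project_api_url(project_url: str) -> str:
    """Hypothetical helper: map a project's web URL to its REST API URL."""
    parts = urlsplit(project_url)
    # GitLab separates the project path from sub-pages with "/-/".
    # Assumption: the instance has no relative URL root such as /gitlab.
    path = parts.path.split("/-/")[0].strip("/")
    encoded = quote(path, safe="")  # slashes become %2F
    return f"{parts.scheme}://{parts.netloc}/api/v4/projects/{encoded}"


def mr_comment_request(project_url: str, mr_iid: int, body: str) -> Request:
    """Hypothetical helper: build (but do not send) a merge request comment."""
    return Request(
        f"{project_api_url(project_url)}/merge_requests/{mr_iid}/notes",
        data=json.dumps({"body": body}).encode("utf-8"),
        headers={"Content-Type": "application/json"},
        method="POST",
    )


url = "https://gitlab.com/acme/platform/api/-/merge_requests/7"  # hypothetical project
print(project_api_url(url))  # https://gitlab.com/api/v4/projects/acme%2Fplatform%2Fapi
```

The request sets no token header. To send it yourself, outside the connector, add a `PRIVATE-TOKEN` header with a token that has the `api` scope.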

The connector is API-only. The token authenticates GitLab API requests, not git operations, so cloning a private project or pushing to any project over HTTPS fails even with the connector in place. To clone a repository into the session workspace, connect it through [GitHub](/docs/claude-tag/admins/configure-github) instead.
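Without a clone, code is still readable one request at a time. This is a minimal sketch of the URLs for listing a directory and fetching a raw file through GitLab's repository endpoints. The helper names, the `acme/app` project, and the `main` default branch are assumptions for illustration.

```python
from urllib.parse import quote, urlencode


def _project_base(host: str, project: str) -> str:
    """Hypothetical helper: API base URL for a project given as "group/name"."""
    encoded = quote(project, safe="")
    return f"https://{host}/api/v4/projects/{encoded}"


def tree_url(host: str, project: str, path: str, ref: str = "main") -> str:
    """URL that lists the entries under `path` (assumes `main` is the branch)."""
    query = urlencode({"path": path, "ref": ref})
    return f"{_project_base(host, project)}/repository/tree?{query}"


def raw_file_url(host: str, project: str, file_path: str, ref: str = "main") -> str:
    """URL that returns a file's raw contents; the file path is URL-encoded."""
    encoded_path = quote(file_path, safe="")
    query = urlencode({"ref": ref})
    return f"{_project_base(host, project)}/repository/files/{encoded_path}/raw?{query}"


# Hypothetical project and file.
print(raw_file_url("gitlab.com", "acme/app", "src/app.py"))
# https://gitlab.com/api/v4/projects/acme%2Fapp/repository/files/src%2Fapp.py/raw?ref=main
```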

The token is auto-injected on every API request to your GitLab host, at the network boundary outside the sandbox. See [how Agent Proxy works](/docs/claude-tag/concepts/agent-identity#agent-proxy).

## Related resources

* [Configure GitHub access](/docs/claude-tag/admins/configure-github): the separate GitHub setup, which uses the Claude GitHub App instead of a token
* [Give Claude access](/docs/claude-tag/admins/add-connections): the full credential-type and allowed-hosts reference