# Connect Gong
Source: https://claude.com/docs/claude-tag/admins/connections/gong

Connect Gong to Claude Tag so it can pull call summaries and deal context. This page covers the dedicated admin account to use, the access key fields, and the URL to allow.

Connecting Gong lets Claude pull call summaries and deal context in any channel where the connector is on. Claude connects with its own credential, not a person's.

Pair this connector with the Gong plugin from Anthropic's plugin marketplace so Claude knows how to call the API. Add the plugin on the [**Skills and plugins**](https://claude.ai/admin-settings/claude-tag?access=plugins) tab. This connector calls Gong's HTTP API. It isn't an MCP server or a member's personal claude.ai connector.

## Create the credential in Gong

A Gong technical admin generates the access key and access key secret. The key is tied to the admin who created it, so use a dedicated admin account where possible.

The credential type is HTTP Basic, so both the access key and the access key secret are required.
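
The sketch below shows why HTTP Basic needs both values: standard Basic auth joins them with a colon and Base64-encodes the result into one `Authorization` header. It assumes the access key fills the username slot and the secret fills the password slot. The `basic_auth_header` helper and the sample values are hypothetical.

```python
import base64


def basic_auth_header(access_key: str, access_key_secret: str) -> str:
    """Hypothetical helper: build an HTTP Basic Authorization header value."""
    if not access_key or not access_key_secret:
        raise ValueError("both the access key and the secret are required")
    # Assumption: access key = username, access key secret = password.
    pair = f"{access_key}:{access_key_secret}".encode("utf-8")
    return "Basic " + base64.b64encode(pair).decode("ascii")


# Placeholder values, not real credentials.
print(basic_auth_header("key", "secret"))  # Basic a2V5OnNlY3JldA==
```

Base64 is an encoding, not encryption, so treat the encoded value as carefully as the secret itself. You don't build this header when you add the connector; the connect form takes the two values separately.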

Gong's own guide for creating the credential is at [help.gong.io](https://help.gong.io/docs/receive-access-to-the-api).

## Add the connector

Go to [**Organization settings > Claude Tag > Claude's connectors**](https://claude.ai/admin-settings/claude-tag?access=connectors), click **Add**, and select **Gong**. In the connect form, fill in these fields:

| Field | Value |
| :- | :- |
| Claude's access key | The access key from Gong |
| Claude's access key secret | The access key secret from Gong |
| Allowed websites | `api.gong.io` (preset) |

Gong assigns each company its own API base URL, such as `us-46459.api.gong.io`. Copy yours from **Company Settings > Ecosystem > API** in Gong. Then open the connect form's **Advanced** tab and enter it under **Allowed websites**.
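
If the value you copy includes a scheme or a path, this minimal sketch reduces it to a bare hostname. It assumes **Allowed websites** expects the same hostname-only form as the `api.gong.io` preset, and that company URLs are subdomains of `api.gong.io` like the example above. The `allowed_website_entry` helper is hypothetical.

```python
from urllib.parse import urlsplit

GONG_API_HOST = "api.gong.io"


def allowed_website_entry(base_url: str) -> str:
    """Hypothetical helper: reduce a copied base URL to its hostname."""
    value = base_url.strip()
    # urlsplit only finds the host after "//", so add it when no scheme is given.
    if "://" not in value:
        value = "//" + value
    host = urlsplit(value).hostname or ""
    # Assumption: valid hosts are api.gong.io or one of its subdomains.
    if host != GONG_API_HOST and not host.endswith("." + GONG_API_HOST):
        raise ValueError(f"not a Gong API host: {host!r}")
    return host


print(allowed_website_entry("https://us-46459.api.gong.io/"))  # us-46459.api.gong.io
```

The leading dot in the suffix check matters: without it, a look-alike host such as `notapi.gong.io` would pass.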

The first credential you add for a service from the **Claude's connectors** tab turns on in every workspace and channel as soon as you save it. To limit its reach, read [where a new connector applies](/docs/claude-tag/admins/add-connections#add-a-connection) before you save. When you're ready, click **Connect** to save the connector.

The Agent Proxy injects the credential at the network boundary, outside the sandbox. See [how Agent Proxy works](/docs/claude-tag/concepts/agent-identity#agent-proxy).
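
As a rough model of that boundary, the sketch below has the sandbox build a request with no credential and a separate step add the `Authorization` header on the way out. It illustrates the idea and isn't the Agent Proxy's implementation. The `inject_credential` function is the example's own helper, and the credential is a placeholder.

```python
from urllib.parse import urlsplit


def inject_credential(
    url: str, headers: dict[str, str], credential: str, allowed_hosts: set[str]
) -> dict[str, str]:
    """Hypothetical proxy step: return outbound headers with the credential added."""
    parts = urlsplit(url)
    # Only requests to an allowed host go through.
    if parts.hostname not in allowed_hosts:
        raise PermissionError(f"request not allowed: {url}")
    # Build a new dict so the sandbox's own headers never hold the secret.
    return {**headers, "Authorization": credential}


allowed = {"api.gong.io", "us-46459.api.gong.io"}
sandbox_headers = {"Accept": "application/json"}  # no credential here

# The credential is a placeholder.
outbound = inject_credential(
    "https://us-46459.api.gong.io/", sandbox_headers, "Basic PLACEHOLDER", allowed
)
print("Authorization" in sandbox_headers)  # False
print("Authorization" in outbound)  # True
```

In this model, a request to a company URL that's missing from the allowed set is refused before any credential is attached.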

## Verify the connection

In a channel where the connector is on, start a new thread and send:

```text wrap theme={null}
@Claude what can you access from this channel?
```

Gong appears in Claude's reply once the connector is live. New threads pick up the connector automatically. In an existing thread, ask Claude to use Gong by name.

## Related resources

* [What this connection adds](/docs/claude-tag/users/use-cases/pull-deal-state): the go-to-market use cases
* [Give Claude access](/docs/claude-tag/admins/add-connections): the full credential-type and allowed-hosts reference