# Connect Google Drive, Calendar, and Gmail
Source: https://claude.com/docs/claude-tag/admins/connections/google

Connect Google Drive, Calendar, and Gmail to Claude Tag so it can read docs, sheets, events, and email. Covers OAuth setup, the service-account option, and what each grants.

Connecting Google Drive, Calendar, and Gmail lets Claude read documents, spreadsheets, calendar events, and email in any channel where the connector is on. Claude connects with its own credential, not a person's.

This connector calls Google's HTTP APIs and is separate from members' personal claude.ai connectors. A member's own Google connector applies in one-to-one DMs. Claude can also [use it in a channel](/docs/claude-tag/concepts/personal-connectors) for that member's own tasks, after the member allows it.

## Choose OAuth or a service account

The **Add a connector** dialog offers two routes to Google:

| Route | When to use |
| :- | :- |
| **Google sign-in** (the **Google Drive**, **Google Calendar**, or **Gmail** entry) | Fastest path. An admin signs in with a Google account that has access to the content Claude needs. |
| **GCP service-account key** (the **Custom connector** entry) | When you want a dedicated non-human identity in Google with auditable access, or need domain-wide delegation across your Workspace. |

Both routes create a credential and an allowed-websites rule for the Google hosts the connector uses.

## Add the connector with Google sign-in

> [!WARNING]
>
> Use a dedicated Google account for this connector (for example, `claude@yourcompany.example.com`), not your own. The connector is shared: anyone in a channel where it's on can ask Claude to read whatever this account can see in Drive, Calendar, and Gmail. A dedicated account starts with no access until you share the specific folders and calendars Claude needs, and keeps its activity under a separate identity in Google's audit log.

Go to [**Organization settings > Claude Tag > Claude's connectors**](https://claude.ai/admin-settings/claude-tag?access=connectors), click **Add**, and select **Google Drive**, **Google Calendar**, or **Gmail**. The connect form lists the Google hosts the connector can reach; there are no scopes to choose.

The first credential you add for a service from the **Claude's connectors** tab is on in every workspace and channel as soon as you save it. To give it narrower reach, see [where a new connector applies](/docs/claude-tag/admins/add-connections#add-a-connection) before you sign in.

Click **Sign in with Google Drive** (or **Sign in with Google Calendar**, or **Sign in with Gmail**), approve the Google consent screen, and the credential is saved.

The connector's reach is whatever the signed-in Google account can see. Share the relevant folders and calendars with that account in Google before testing.
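
You can share content from the Drive and Calendar apps, or script it. The following is a minimal sketch that builds read-only sharing requests for one folder and one calendar, using the Drive `permissions` and Calendar `acl` endpoints. The helper name `share_requests`, the IDs, and the token are hypothetical; the token is assumed to belong to someone who is allowed to share that content.

```python
import json
import urllib.parse
import urllib.request

API = "https://www.googleapis.com"


def share_requests(folder_id, calendar_id, email, token):
    """Hypothetical helper: build, but don't send, two read-only sharing requests."""

    def post(path, body):
        return urllib.request.Request(
            API + path,
            data=json.dumps(body).encode(),
            headers={
                "Authorization": f"Bearer {token}",
                "Content-Type": "application/json",
            },
            method="POST",
        )

    # Percent-encode the IDs, since calendar IDs often contain "@".
    folder = urllib.parse.quote(folder_id, safe="")
    calendar = urllib.parse.quote(calendar_id, safe="")

    drive_request = post(
        f"/drive/v3/files/{folder}/permissions",
        {"type": "user", "role": "reader", "emailAddress": email},
    )
    calendar_request = post(
        f"/calendar/v3/calendars/{calendar}/acl",
        {"role": "reader", "scope": {"type": "user", "value": email}},
    )
    return drive_request, calendar_request


# Placeholder IDs and token (assumptions); replace them with your own values.
drive_request, calendar_request = share_requests(
    "FOLDER_ID", "team@example.com", "claude@yourcompany.example.com", "TOKEN"
)
```

To send either request, pass it to `urllib.request.urlopen`. The `reader` role lets the dedicated account view the shared folder and calendar without editing them.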

## Add the connector with a service account

Go to [**Organization settings > Claude Tag > Claude's connectors**](https://claude.ai/admin-settings/claude-tag?access=connectors), click **Add**, and select **Custom connector**. In the connect form, fill in these fields:

| Field | Value |
| :- | :- |
| Name | A name for the connector, such as `Google Workspace` |
| Credential type | **GCP access token (with Service Account Key)** |
| GCP service account key (JSON) | The JSON key file from Google Cloud Console |
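| Scopes (optional) | The Google API scopes to request (for example `https://www.googleapis.com/auth/drive.readonly`). If you leave the field empty, the connector requests `https://www.googleapis.com/auth/cloud-platform`, which covers Google Cloud services rather than Drive, Calendar, or Gmail, so set this field for Workspace data. |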
| Subject (optional) | A user email to impersonate via domain-wide delegation. Set this for Workspace data (Drive, Calendar, Gmail, Docs). |
| Allowed websites | `*.googleapis.com` |
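
Google Cloud Console also exports OAuth client files as JSON, and they're easy to confuse with service account keys. The following is a small local sanity check you could run before pasting the key. The `check_key` helper is hypothetical, and the list of required fields is an assumption based on a typical service account key file, not the form's own validation rules.

```python
import json

# Assumption: fields found in a typical service account key file.
REQUIRED_FIELDS = ("client_email", "client_id", "private_key", "token_uri")


def check_key(text):
    """Hypothetical helper: return a list of problems (empty if the key looks usable)."""
    key = json.loads(text)
    problems = []
    if key.get("type") != "service_account":
        problems.append("not a service account key")
    # Report every required field that is absent or empty.
    problems += [f"missing field: {name}" for name in REQUIRED_FIELDS if not key.get(name)]
    return problems


# Placeholder values only; never commit a real key file.
sample_key = json.dumps({
    "type": "service_account",
    "client_email": "claude@my-project.iam.gserviceaccount.com",
    "client_id": "123456789",
    "private_key": "PLACEHOLDER",
    "token_uri": "https://oauth2.googleapis.com/token",
})
print(check_key(sample_key))  # []
```

The check only looks at the file's shape; it can't tell you whether the key is still active. Note the `client_id` value, because the Google Admin console identifies a service account by its client ID when you set up domain-wide delegation.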

The first credential you add for a service from the **Claude's connectors** tab is on in every workspace and channel as soon as you save it. To give it narrower reach, see [where a new connector applies](/docs/claude-tag/admins/add-connections#add-a-connection) first. Then click **Connect** to save the connector.

> [!NOTE]
>
> `*.googleapis.com` covers Cloud Storage too, so [signed URLs and downloads of large Go modules can fail](/docs/claude-tag/admins/federated-access/limits#cloud-storage-requests-and-tools) in channels where this connector is on. If Claude doesn't need the connector for Cloud Storage, list the Google API hosts that it does need instead.
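
To see why the wildcard catches Cloud Storage, here is a rough sketch that compares it with an explicit host list. A wildcard as the leftmost label, such as `*.googleapis.com`, matches any subdomain but not the name itself. The `allowed` helper and the narrower host list are illustrative; confirm the hosts for the APIs you actually use.

```python
def allowed(host, patterns):
    """Illustrative helper: True if the host matches any pattern (a leftmost "*." matches any subdomain)."""
    host = host.lower()
    return any(
        host.endswith(pattern[1:]) if pattern.startswith("*.") else host == pattern
        for pattern in patterns
    )


WILDCARD = ["*.googleapis.com"]
# Hosts for the Drive and Calendar, Gmail, Docs, and Sheets APIs.
NARROW = [
    "www.googleapis.com",
    "gmail.googleapis.com",
    "docs.googleapis.com",
    "sheets.googleapis.com",
]

print(allowed("storage.googleapis.com", WILDCARD))  # True
print(allowed("storage.googleapis.com", NARROW))    # False
print(allowed("gmail.googleapis.com", NARROW))      # True
```

The explicit list takes more upkeep, since each new API may need its own entry, but it leaves `storage.googleapis.com` outside the connector's rule.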

For Google Workspace data (Drive, Calendar, Gmail, Docs), the service account needs domain-wide delegation configured in your Google Admin console. In the service account's domain-wide delegation entry, list every scope you entered in **Scopes**, or `https://www.googleapis.com/auth/cloud-platform` if you left **Scopes** empty. Google's guide is at [developers.google.com/identity/protocols/oauth2/service-account](https://developers.google.com/identity/protocols/oauth2/service-account#delegatingauthority).
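
In Google's service account flow, the token request carries a signed JWT whose claims name the account, the scopes, and the user to impersonate. The following sketch shows how the **Scopes** and **Subject** fields could map onto those claims, assuming the connector follows that standard flow. The `delegation_claims` helper and the email addresses are hypothetical, and signing is left out.

```python
import time

DEFAULT_SCOPE = "https://www.googleapis.com/auth/cloud-platform"
TOKEN_URI = "https://oauth2.googleapis.com/token"


def delegation_claims(client_email, scopes=(), subject=None, now=None):
    """Hypothetical helper: build the unsigned JWT claim set for a token request."""
    issued_at = int(time.time()) if now is None else now
    claims = {
        "iss": client_email,
        # Scopes are space-separated; an empty list falls back to the default scope.
        "scope": " ".join(scopes) or DEFAULT_SCOPE,
        "aud": TOKEN_URI,
        "iat": issued_at,
        "exp": issued_at + 3600,  # one hour after issue, the maximum Google accepts
    }
    if subject:
        # The user to impersonate through domain-wide delegation.
        claims["sub"] = subject
    return claims


# Placeholder addresses (assumptions).
claims = delegation_claims(
    "claude@my-project.iam.gserviceaccount.com",
    scopes=["https://www.googleapis.com/auth/drive.readonly"],
    subject="claude@yourcompany.example.com",
)
```

Without a `sub` claim, the token represents the service account itself rather than a Workspace user, which is why **Subject** matters for Workspace data.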

Google refuses the token request when the domain-wide delegation entry is missing one of the requested scopes. Claude then reports HTTP 502 with a reason that starts with `injection failed ("<connection name>")`.
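
One way to troubleshoot this error is to compare the two scope lists directly. This minimal sketch assumes you copy the delegation entry as a comma-separated string and that scopes must match exactly. The `missing_scopes` helper and the sample scopes are hypothetical.

```python
DEFAULT_SCOPE = "https://www.googleapis.com/auth/cloud-platform"


def missing_scopes(requested, delegated_csv):
    """Hypothetical helper: list requested scopes absent from the delegation entry."""
    # An empty Scopes field means the connector requests the default scope.
    needed = set(requested) or {DEFAULT_SCOPE}
    # Assumption: the entry is comma-separated and compared as exact strings.
    granted = {scope.strip() for scope in delegated_csv.split(",") if scope.strip()}
    return sorted(needed - granted)


# Sample values (assumptions): two scopes requested, only one delegated.
requested = [
    "https://www.googleapis.com/auth/drive.readonly",
    "https://www.googleapis.com/auth/gmail.readonly",
]
delegated = "https://www.googleapis.com/auth/drive.readonly"

print(missing_scopes(requested, delegated))
# ['https://www.googleapis.com/auth/gmail.readonly']
```

Add each scope it returns to the delegation entry, or remove that scope from **Scopes** if Claude doesn't need it.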

The Agent Proxy injects the credential at the network boundary, outside the sandbox. See [how Agent Proxy works](/docs/claude-tag/concepts/agent-identity#agent-proxy).
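
As a rough mental model only, not the Agent Proxy's actual code, injection at the boundary can be pictured as follows: the sandbox sends a request with no credential, and the proxy adds one on the way out. The `inject_credential` and `get_token` names are made up for illustration.

```python
from fnmatch import fnmatchcase
from urllib.parse import urlsplit


def inject_credential(url, headers, patterns, get_token):
    """Hypothetical proxy step: return outgoing headers without changing the input."""
    parts = urlsplit(url)
    host = parts.hostname or ""
    matches = any(fnmatchcase(host, pattern) for pattern in patterns)
    if not matches:
        # Not one of this connector's hosts, so no credential is added.
        return dict(headers)
    # The token is fetched on the proxy side and added to a copy of the headers.
    return {**headers, "Authorization": f"Bearer {get_token()}"}


sandbox_headers = {"Accept": "application/json"}
outgoing = inject_credential(
    "https://www.googleapis.com/drive/v3/files",
    sandbox_headers,
    ["*.googleapis.com"],
    lambda: "PLACEHOLDER_TOKEN",  # stands in for a real token source
)
```

In this model `sandbox_headers` never holds the token, so code running in the sandbox has no credential to read.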

## Verify the connection

Start a new thread in a channel where the connector is on, and ask:

```text
@Claude what can you access from this channel?
```

Google Drive, Calendar, or Gmail appears in the list once the connector is live. New threads pick up the connector on their own; in an existing thread, ask Claude to use the service by name.

To confirm the connector works, ask Claude in the same thread to read something from the service, such as today's calendar events or a named document.

## Related resources

* [What this connection adds](/docs/claude-tag/users/use-cases/find-answers): grounding answers in your team's documents
* [Give Claude access](/docs/claude-tag/admins/add-connections): the full credential-type and allowed-hosts reference