# Connect HubSpot
Source: https://claude.com/docs/claude-tag/admins/connections/hubspot

Connect HubSpot to Claude Tag so it can read pipeline, deal, and contact data. Covers the private app to create, the token field to fill in, and the host to allow.

Connecting HubSpot lets Claude pull pipeline, deal, and contact state in any channel where the connector is on. Claude connects with its own credential, not a person's.

This connector calls HubSpot's HTTP API. It isn't an MCP server or a member's personal claude.ai connector. Pair it with the HubSpot plugin from Anthropic's plugin marketplace so Claude knows how to call the API.
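
To show what "calls the HTTP API" can look like in practice, here is a minimal sketch that pages through deals and counts them by pipeline and stage. It is not the plugin's implementation. The `/crm/v3/objects/deals` path, the property names, and the `paging.next.after` cursor are assumptions based on HubSpot's CRM v3 API, and `deals_url`, `iter_deals`, `count_by_stage`, and `fetch_json` are hypothetical names.

```python
from collections import Counter
from urllib.parse import urlencode

BASE_URL = "https://api.hubapi.com"


def deals_url(after=None, limit=100):
    """Build the URL for one page of deals (hypothetical helper)."""
    # Assumption: CRM v3 path and these deal property names.
    params = {"limit": limit, "properties": "dealname,pipeline,dealstage"}
    if after is not None:
        params["after"] = after
    return f"{BASE_URL}/crm/v3/objects/deals?{urlencode(params)}"


def iter_deals(fetch_json):
    """Yield every deal; fetch_json takes a URL and returns parsed JSON."""
    after = None
    while True:
        page = fetch_json(deals_url(after))
        yield from page.get("results", [])
        # Assumption: the last page has no paging.next.after cursor.
        after = page.get("paging", {}).get("next", {}).get("after")
        if after is None:
            return


def count_by_stage(deals):
    """Count deals per (pipeline, stage) pair."""
    return Counter(
        (deal["properties"]["pipeline"], deal["properties"]["dealstage"])
        for deal in deals
    )
```

The sketch takes `fetch_json` as an argument and never handles a token, so the paging logic stays separate from how requests are authenticated.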

## Create the credential in HubSpot

Create a private app, select the read scopes you need (typically `crm.objects.contacts.read`, `crm.objects.companies.read`, and `crm.objects.deals.read`), and copy its token for the connect form. The private app acts as its own identity in HubSpot's audit log.

HubSpot's own guide for creating the credential is at [developers.hubspot.com](https://developers.hubspot.com/docs/apps/legacy-apps/private-apps/overview).
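
You may want to confirm that the token and its scopes work before you add the connector. This minimal sketch tries to read one record per scope. It assumes HubSpot's CRM v3 object paths, bearer-token authentication, and that HubSpot answers 401 for a bad token and 403 for a missing scope. The `HUBSPOT_TOKEN` variable and the helper names are hypothetical.

```python
import os
from urllib.error import HTTPError
from urllib.request import Request, urlopen

# Assumption: each read scope is exercised by its CRM v3 object endpoint.
SCOPE_PATHS = {
    "crm.objects.contacts.read": "/crm/v3/objects/contacts",
    "crm.objects.companies.read": "/crm/v3/objects/companies",
    "crm.objects.deals.read": "/crm/v3/objects/deals",
}


def build_request(scope, token):
    """Build a GET request for a single record (hypothetical helper)."""
    url = f"https://api.hubapi.com{SCOPE_PATHS[scope]}?limit=1"
    # Assumption: private app tokens are sent as bearer tokens.
    return Request(url, headers={"Authorization": f"Bearer {token}"})


def explain(status):
    """Translate an HTTP status code into a likely cause."""
    # Assumption: 401 means a bad token and 403 means a missing scope.
    meanings = {200: "ok", 401: "token rejected", 403: "scope likely missing"}
    return meanings.get(status, f"unexpected status {status}")


def check_scope(scope, token):
    """Send the request and describe the result."""
    try:
        with urlopen(build_request(scope, token), timeout=10) as response:
            return explain(response.status)
    except HTTPError as error:
        return explain(error.code)


# Only contact HubSpot when the hypothetical HUBSPOT_TOKEN variable is set.
if __name__ == "__main__" and os.environ.get("HUBSPOT_TOKEN"):
    for scope in SCOPE_PATHS:
        print(f"{scope}: {check_scope(scope, os.environ['HUBSPOT_TOKEN'])}")
```

Reading the token from an environment variable keeps it out of the script. If you selected different scopes, adjust `SCOPE_PATHS` to match.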

## Add the connector

Go to [**Organization settings > Claude Tag > Claude's connectors**](https://claude.ai/admin-settings/claude-tag?access=connectors), click **Add**, and select **HubSpot**. Then fill in these fields in the connect form:

| Field | Value |
| :- | :- |
| Claude's private app token | The private app token from HubSpot |
| Allowed websites | `api.hubapi.com` (preset) |

If the connect form offers to include the HubSpot plugin, leave that box selected; otherwise, add the plugin on the [**Skills and plugins**](https://claude.ai/admin-settings/claude-tag?access=plugins) tab.

The first credential you add for a service from the **Claude's connectors** tab turns on in every workspace and channel as soon as you save it. To give it narrower reach, see [where a new connector applies](/docs/claude-tag/admins/add-connections#add-a-connection) before you save. Then click **Connect** to save the connector.

The Agent Proxy injects the credential at the network boundary, outside the sandbox. See [how Agent Proxy works](/docs/claude-tag/concepts/agent-identity#agent-proxy).
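
As a rough mental model only, injecting a credential at the boundary can be sketched as a function that runs outside the sandbox: the request arrives without a token, and the token is attached only when the host matches the allowed website. This is not the Agent Proxy's implementation, and the name `prepare_outbound` is for illustration. The sketch covers only this connector's allowed website.

```python
from urllib.parse import urlsplit

# Mirrors the Allowed websites preset from the connect form.
ALLOWED_HOSTS = {"api.hubapi.com"}


def prepare_outbound(url, headers, token):
    """Return the headers to send upstream (hypothetical proxy-side helper)."""
    parts = urlsplit(url)
    # This list is the only rule in the sketch, so hosts outside it are refused.
    if parts.hostname not in ALLOWED_HOSTS:
        raise PermissionError(f"not allowed: {parts.hostname}")
    # Copy the headers.
    outbound = dict(headers)
    # HubSpot's API takes a private app token as a bearer token.
    outbound["Authorization"] = f"Bearer {token}"
    return outbound
```

In this model the sandbox's own headers are copied rather than modified, so the token exists only on the outbound side. The exact hostname match also means a lookalike such as `api.hubapi.com.example.com` never receives it.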

## Verify the connection

In a channel where the connector is on, start a new thread and ask:

```text wrap theme={null}
@Claude what can you access from this channel?
```

HubSpot appears in Claude's list once the connector is live. New threads pick up the connector on their own; in an existing thread, ask Claude to use HubSpot by name.

## Related resources

* [What this connection adds](/docs/claude-tag/users/use-cases/pull-deal-state): the go-to-market use cases
* [Give Claude access](/docs/claude-tag/admins/add-connections): the full credential-type and allowed-hosts reference