# Connect Linear
Source: https://claude.com/docs/claude-tag/admins/connections/linear

Connect Linear to Claude Tag so it can file tickets and post status updates. Covers the dedicated account to create, the token fields, and the URL to allow.

Connecting Linear lets Claude file tickets and post status updates from a thread in any channel where the connector is on. Claude connects with its own credential, not a person's.

Pair this connector with the Linear plugin from Anthropic's plugin marketplace so Claude knows how to call the API. This connector calls Linear's HTTP API. It isn't an MCP server or a member's personal claude.ai connector.
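
To make "calls Linear's HTTP API" concrete, here is a minimal sketch of a request that files a ticket. It assumes Linear's GraphQL endpoint at `https://api.linear.app/graphql` and its `issueCreate` mutation. The `build_issue_request` helper is hypothetical, and the plugin may shape its calls differently.

```python
import json
import urllib.request

# Assumption: Linear's GraphQL endpoint.
LINEAR_URL = "https://api.linear.app/graphql"

# Assumption: the issueCreate mutation, returning the new issue's key and link.
ISSUE_CREATE = """
mutation CreateIssue($input: IssueCreateInput!) {
  issueCreate(input: $input) {
    success
    issue { identifier url }
  }
}
"""


def build_issue_request(
    team_id: str, title: str, description: str
) -> urllib.request.Request:
    """Hypothetical helper: build (but don't send) a request that files a ticket."""
    payload = {
        "query": ISSUE_CREATE,
        # Passing values as variables keeps thread text out of the query string.
        "variables": {
            "input": {"teamId": team_id, "title": title, "description": description}
        },
    }
    # Placeholder Authorization value here: the connector supplies the credential.
    return urllib.request.Request(
        LINEAR_URL,
        data=json.dumps(payload).encode("utf-8"),
        headers={"Authorization": "placeholder", "Content-Type": "application/json"},
        method="POST",
    )
```

The sketch sends a placeholder instead of the API key on purpose, since the Agent Proxy adds the key outside the sandbox.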

## Create the credential in Linear

Create a personal API key from a dedicated Linear seat for Claude, not from your own account, so Claude's activity appears under that seat in Linear's audit log.

Scope the key to specific Linear teams when you create it. Linear is the only place you can limit which projects Claude can write to. The key starts with `lin_api_`.

Linear's own guide for creating the credential is at [linear.app](https://linear.app/developers/graphql#personal-api-keys).
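
Before you paste the key into the connect form, you may want to confirm that it belongs to the dedicated seat. This is a minimal sketch, assuming Linear's GraphQL endpoint at `https://api.linear.app/graphql` and a personal key sent as-is in the `Authorization` header. The helper names and the `LINEAR_API_KEY` variable are hypothetical.

```python
import json
import os
import urllib.request

# Assumption: Linear's GraphQL endpoint.
LINEAR_URL = "https://api.linear.app/graphql"

# Assumption: viewer is the key's owner.
WHOAMI = "{ viewer { name } }"


def build_check_request(api_key: str) -> urllib.request.Request:
    """Hypothetical helper: build a read-only request that identifies the key."""
    if not api_key.startswith("lin_api_"):
        raise ValueError("expected a personal API key starting with lin_api_")
    return urllib.request.Request(
        LINEAR_URL,
        data=json.dumps({"query": WHOAMI}).encode("utf-8"),
        # Assumption: personal keys are sent without a "Bearer" prefix.
        headers={"Authorization": api_key, "Content-Type": "application/json"},
        method="POST",
    )


def summarize(response: dict) -> str:
    """Hypothetical helper: return the seat name."""
    if response.get("errors"):
        raise RuntimeError(response["errors"])
    return response["data"]["viewer"]["name"]


# Only calls Linear when the hypothetical LINEAR_API_KEY variable is set.
if __name__ == "__main__" and "LINEAR_API_KEY" in os.environ:
    request = build_check_request(os.environ["LINEAR_API_KEY"])
    with urllib.request.urlopen(request) as reply:
        seat = summarize(json.load(reply))
    print(f"Seat: {seat}")
```

If the seat name is your own, create a new key from the dedicated seat instead.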

## Add the connector

Go to [**Organization settings > Claude Tag > Claude's connectors**](https://claude.ai/admin-settings/claude-tag?access=connectors), click **Add**, and select **Linear**. Fill in these fields in the connect form:

| Field | Value |
| :- | :- |
| Claude's API key | The API key from Linear |
| Allowed websites | `api.linear.app` (preset) |

If the connect form offers to include the Linear plugin, leave that box selected. Otherwise, add the plugin on the [**Skills and plugins**](https://claude.ai/admin-settings/claude-tag?access=plugins) tab.

The first credential you add for a service from the **Claude's connectors** tab is on in every workspace and channel as soon as you save it. To give it narrower reach, see [where a new connector applies](/docs/claude-tag/admins/add-connections#add-a-connection) before you save.

Click **Connect** to save the connector.

The Agent Proxy injects the credential at the network boundary, outside the sandbox. See [how Agent Proxy works](/docs/claude-tag/concepts/agent-identity#agent-proxy).
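
As a rough mental model only, not the Agent Proxy's actual code, injection at the boundary can be sketched as a step that adds the key to requests bound for the allowed host. The `inject_credential` function is for illustration.

```python
from urllib.parse import urlsplit


def inject_credential(
    url: str, headers: dict[str, str], credentials: dict[str, str]
) -> dict[str, str]:
    """Hypothetical model: return outbound headers, adding a key for known hosts."""
    parts = urlsplit(url)
    # Copy the headers so the caller's dict (the sandbox side) never holds the key.
    outbound = dict(headers)
    # The key is added only for a host named when the credential was added.
    if parts.hostname in credentials:
        outbound["Authorization"] = credentials[parts.hostname]
    return outbound


# Placeholder key, held outside the sandbox and keyed by the allowed website.
credentials = {"api.linear.app": "lin_api_placeholder"}
sandbox_headers = {"Content-Type": "application/json"}

to_linear = inject_credential(
    "https://api.linear.app/graphql", sandbox_headers, credentials
)
to_other = inject_credential("https://example.com/", sandbox_headers, credentials)
```

In this model, `to_linear` carries the key while `to_other` and `sandbox_headers` do not, so the sandbox holds no stored credential.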

## Verify the connection

In a channel where the connector is on, start a new thread and ask:

```text wrap theme={null}
@Claude what can you access from this channel?
```

Linear appears in the list once the connector is live. New threads pick up the connector on their own; in an existing thread, ask Claude to use the service by name.

## Related resources

* [What this connection adds](/docs/claude-tag/users/use-cases/create-artifacts): the issue-tracking use cases
* [Give Claude access](/docs/claude-tag/admins/add-connections): the full credential-type and allowed-hosts reference