# Connect Notion
Source: https://claude.com/docs/claude-tag/admins/connections/notion

Connect Notion to Claude Tag so it can read and search your Notion workspace. This page covers the internal integration to create, the secret to enter, and the host to allow.

Connecting Notion lets Claude ground answers in your Notion workspace in any channel where the connector is on. Claude connects with its own credential, not a person's.

This connector calls Notion's HTTP API directly; it isn't an MCP server or a member's personal claude.ai connector. Pair it with the Notion plugin from Anthropic's plugin marketplace so Claude knows how to call the API.

## Create the credential in Notion

Create an internal integration in Notion, then share with it the specific pages or databases Claude should read. Claude can't reach a page or database until it's shared with the integration.

Notion's own guide for creating the credential is at [developers.notion.com](https://developers.notion.com/docs/create-a-notion-integration).
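
To check what you shared before adding the connector, you can query Notion's search endpoint with the integration secret from your own machine. This is a minimal sketch, not part of the Claude Tag setup. The `NOTION_SECRET` variable and both helper functions are hypothetical names.

```python
import json
import os
import urllib.request

NOTION_VERSION = "2025-09-03"


def build_search_request(secret: str) -> urllib.request.Request:
    """Hypothetical helper: build a search request with no query text."""
    return urllib.request.Request(
        "https://api.notion.com/v1/search",
        data=json.dumps({"page_size": 10}).encode("utf-8"),
        headers={
            "Authorization": f"Bearer {secret}",
            "Notion-Version": NOTION_VERSION,
            "Content-Type": "application/json",
        },
        method="POST",
    )


def summarize(payload: dict) -> list:
    """Hypothetical helper: return (object type, ID) for each search result."""
    return [(item["object"], item["id"]) for item in payload.get("results", [])]


if __name__ == "__main__":
    # Hypothetical variable name; keeps the secret out of the script itself.
    secret = os.environ.get("NOTION_SECRET")
    if secret:
        request = build_search_request(secret)
        with urllib.request.urlopen(request, timeout=10) as response:
            for object_type, object_id in summarize(json.load(response)):
                print(object_type, object_id)
    else:
        print("Set NOTION_SECRET to run this check.")
```

The script prints only the first page of results. If it prints nothing, the likely cause is that nothing has been shared with the integration yet.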

## Add the connector

Go to [**Organization settings > Claude Tag > Claude's connectors**](https://claude.ai/admin-settings/claude-tag?access=connectors), click **Add**, and select **Notion**. Fill in these fields in the connect form.

| Field | Value |
| :- | :- |
| Claude's integration secret | The internal integration secret from Notion |
| Allowed websites | `api.notion.com` (preset) |

If the connect form offers to include the Notion plugin, leave that box selected; otherwise, add the plugin on the [**Skills and plugins**](https://claude.ai/admin-settings/claude-tag?access=plugins) tab.

The first credential you add for a service from the **Claude's connectors** tab turns on in every workspace and channel as soon as you save it. To give it narrower reach, see [where a new connector applies](/docs/claude-tag/admins/add-connections#add-a-connection) before saving. When you're ready, click **Connect** to save the connector.

The Agent Proxy injects the credential at the network boundary, outside the sandbox. See [how Agent Proxy works](/docs/claude-tag/concepts/agent-identity#agent-proxy).
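
The toy model below illustrates why the secret stays out of the sandbox: the request leaves without a credential, and the credential is attached afterward based on the destination host. It isn't Agent Proxy's implementation. The `inject_credential` helper is hypothetical.

```python
from urllib.parse import urlsplit


def inject_credential(url: str, headers: dict, credentials: dict) -> dict:
    """Hypothetical helper: return the headers to forward for this URL."""
    parts = urlsplit(url)
    forwarded = dict(headers)  # copy, so the sandbox's headers stay unchanged
    secret = credentials.get(parts.hostname)
    if secret is not None:
        forwarded["Authorization"] = f"Bearer {secret}"
    return forwarded


# Held outside the sandbox; the value is a placeholder, not a real secret.
credentials = {"api.notion.com": "placeholder-secret"}

# Built inside the sandbox, with no credential attached.
sandbox_headers = {"Content-Type": "application/json"}

sent = inject_credential("https://api.notion.com/v1/search", sandbox_headers, credentials)
print("Authorization" in sent)             # True
print("Authorization" in sandbox_headers)  # False
```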

## Verify the connection

Start a new thread in a channel where the connector is on, and ask:

```text wrap theme={null}
@Claude what can you access from this channel?
```

Notion appears in Claude's list once the connector is live. New threads pick up the connector automatically; in an existing thread, ask Claude to use Notion by name.

## Related resources

* [What this connection adds](/docs/claude-tag/users/use-cases/find-answers): the knowledge and docs use cases
* [Give Claude access](/docs/claude-tag/admins/add-connections): the full credential-type and allowed-hosts reference