# Per-service connection guides
Source: https://claude.com/docs/claude-tag/admins/connections/overview

Step-by-step setup for each tool Claude Tag can connect to.

Each guide covers one service: how to create a dedicated account and its credential, what to paste into the connect form, and which URL to enter as the **Allowed websites** value. For the model behind connectors (credential types, Agent Proxy, allowed websites, bundles), see [Give Claude access](/docs/claude-tag/admins/add-connections).
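
If you are setting up several services, it can help to record those items per service before you open the connect form. The following is a minimal sketch, not a Claude Tag format. The `ConnectorPlan` class, its fields, and the example values are hypothetical. For **Allowed websites**, use the value in the service's guide.

```python
from dataclasses import dataclass


@dataclass(frozen=True)
class ConnectorPlan:
    """Hypothetical planning record for one service (not a Claude Tag type)."""

    service: str
    account: str           # the dedicated account created for Claude
    credential_ref: str    # where the secret is stored, not the secret itself
    allowed_websites: str  # the value given in the service's guide


# Hypothetical example values.
plan = ConnectorPlan(
    service="Example Tracker",
    account="claude@yourcompany.example.com",
    credential_ref="vault/example-tracker/claude",
    allowed_websites="api.tracker.example.com",
)
print(plan.allowed_websites)  # api.tracker.example.com
```

Storing a reference to the secret instead of the secret itself keeps the record safe to share with other admins.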

> [!WARNING]
>
> Always connect a dedicated account for Claude (for example, `claude@yourcompany.example.com`), not your personal login. Anyone in a channel where the connector applies can use it through Claude, so whatever this account can reach is available to every member of those channels. See [Create a dedicated account per service](/docs/claude-tag/admins/add-connections#create-a-dedicated-account-per-service). Before you add a connector, see [where a new connector applies](/docs/claude-tag/admins/add-connections#where-a-new-connector-applies).
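
In other words, the people who can reach the account's data are the combined members of every channel where the connector applies. This minimal sketch shows that calculation. The function, the two mappings, and the channel and member names are hypothetical, and it assumes you fill them in by hand rather than from a Claude Tag API.

```python
def members_with_access(
    connector: str,
    channel_connectors: dict[str, set[str]],
    channel_members: dict[str, set[str]],
) -> set[str]:
    """Hypothetical helper: everyone in any channel where the connector applies."""
    reachable: set[str] = set()
    for channel, connectors in channel_connectors.items():
        if connector in connectors:
            # Every member of this channel can use the connector through Claude.
            reachable |= channel_members.get(channel, set())
    return reachable


# Hypothetical data, filled in by hand.
channel_connectors = {
    "#billing": {"Stripe"},
    "#support": {"Stripe", "Linear"},
    "#eng": {"Linear"},
}
channel_members = {
    "#billing": {"ana", "ben"},
    "#support": {"ben", "chen"},
    "#eng": {"dev"},
}

print(sorted(members_with_access("Stripe", channel_connectors, channel_members)))
# ['ana', 'ben', 'chen']
```

If anyone in the result shouldn't see what the account can see, narrow the account's permissions or the channels where the connector applies.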

| Service | Category | Guide |
| :- | :- | :- |
| Datadog | Monitoring | [Connect Datadog](/docs/claude-tag/admins/connections/datadog) |
| Sentry | Monitoring | [Connect Sentry](/docs/claude-tag/admins/connections/sentry) |
| PagerDuty | Monitoring | [Connect PagerDuty](/docs/claude-tag/admins/connections/pagerduty) |
| Linear | Issue tracking | [Connect Linear](/docs/claude-tag/admins/connections/linear) |
| Asana | Issue tracking | [Connect Asana](/docs/claude-tag/admins/connections/asana) |
| Jira and Confluence | Issue tracking | [Connect Jira and Confluence](/docs/claude-tag/admins/connections/atlassian) |
| Notion | Knowledge and docs | [Connect Notion](/docs/claude-tag/admins/connections/notion) |
| Google (Drive, Calendar, Gmail) | Knowledge and docs | [Connect Google](/docs/claude-tag/admins/connections/google) |
| HubSpot | Go-to-market | [Connect HubSpot](/docs/claude-tag/admins/connections/hubspot) |
| Salesforce | Go-to-market | [Connect Salesforce](/docs/claude-tag/admins/connections/salesforce) |
| Gong | Go-to-market | [Connect Gong](/docs/claude-tag/admins/connections/gong) |
| GitLab | Code | [Connect GitLab](/docs/claude-tag/admins/connections/gitlab) |
| BigQuery (custom) | Data warehouse | [Connect BigQuery](/docs/claude-tag/admins/connections/bigquery) |
| Snowflake | Data warehouse | [Connect Snowflake](/docs/claude-tag/admins/connections/snowflake) |
| Amplitude | Product analytics | [Connect Amplitude](/docs/claude-tag/admins/connections/amplitude) |
| Stripe | Billing | [Connect Stripe](/docs/claude-tag/admins/connections/stripe) |
| Vercel | Deployments | [Connect Vercel](/docs/claude-tag/admins/connections/vercel) |

GitHub access is managed through the Claude GitHub App rather than through a credential; see [Configure GitHub access](/docs/claude-tag/admins/configure-github).

Services marked (custom) aren't in the **Add a connector** list. Add each one with **Custom connector**, following its guide.

## Connect a service that has no guide

You can add any app that has an API, including services with no guide on this page, as a custom connector or a custom MCP server. See [Connect a custom service](/docs/claude-tag/admins/connections/custom) for the credential types and form fields.
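
Without a guide to follow, it can help to confirm that the credential works against the service's API before you enter it in the form. This is a minimal sketch, assuming the service accepts a bearer token in the `Authorization` header and has a read-only endpoint you can call safely. The `check_credential` function and its result strings are hypothetical, and services that use another credential type need a different header.

```python
import urllib.error
import urllib.request


def check_credential(url, token, open_url=urllib.request.urlopen):
    """Hypothetical preflight check: send one GET request and describe the result."""
    # Assumption: the service uses bearer-token authentication.
    request = urllib.request.Request(
        url, headers={"Authorization": f"Bearer {token}"}
    )
    try:
        with open_url(request, timeout=10):
            return "ok"
    except urllib.error.HTTPError as err:
        # The service answered, but with an error status.
        if err.code == 401:
            return "credential rejected"
        if err.code == 403:
            return "credential lacks permission"
        return f"HTTP {err.code}"
    except OSError as err:
        # DNS failures, refused connections, and timeouts end up here.
        return f"unreachable: {err}"
```

Call it with a read-only URL from the service's API reference and the dedicated account's token, for example `check_credential("https://api.example.com/v1/me", token)` (a placeholder URL). This check runs from your machine, so an `ok` result confirms the credential but not the **Allowed websites** value.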

## When a connector fails after setup

If Claude says it can't reach a service you connected, start with the checks at the top of [Troubleshoot Claude Tag setup](/docs/claude-tag/admins/troubleshooting). Open the channel's page from the **Channels** tab under **Claude's access** and confirm the connector is listed in that page's **Claude's access** table. Then rerun your test request in a new thread.

Two entries on the troubleshooting page cover connector failures directly:

* [A connection works in one channel but not another](/docs/claude-tag/admins/troubleshooting#a-connection-works-in-one-channel-but-not-another): the connector, or the bundle that holds it, likely doesn't apply to the failing channel.
* [I hit an authentication error and couldn't finish this turn](/docs/claude-tag/admins/troubleshooting#i-hit-an-authentication-error-and-couldn%E2%80%99t-finish-this-turn): Claude posts that message when its own request fails an authentication check. A failing credential for a connected service looks different: it surfaces as a tool error inside Claude's reply.
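
The checks in this section can be sketched as a short decision function. It is a rough summary rather than the official troubleshooting flow: the `Symptom` values, the `next_step` function, the order of its checks, and its messages are hypothetical, and the troubleshooting page takes precedence.

```python
from enum import Enum, auto


class Symptom(Enum):
    """Hypothetical labels for what you see in the channel."""

    AUTH_ERROR_MESSAGE = auto()  # "I hit an authentication error and couldn't finish this turn"
    TOOL_ERROR_IN_REPLY = auto() # a tool error inside Claude's reply
    CANNOT_REACH = auto()        # Claude says it can't reach the service


def next_step(symptom: Symptom, listed_in_channel: bool) -> str:
    """Hypothetical helper: suggest where to look first."""
    if symptom is Symptom.AUTH_ERROR_MESSAGE:
        # This message is about Claude's own request, not the service's credential.
        return "mention Claude in the same thread after a few minutes"
    if not listed_in_channel:
        # Missing from the channel's Claude's access table.
        return "apply the connector or its bundle to this channel"
    if symptom is Symptom.TOOL_ERROR_IN_REPLY:
        # A connected service's failing credential surfaces as a tool error.
        return "check the service's credential"
    return "rerun the test in a new thread"


print(next_step(Symptom.CANNOT_REACH, listed_in_channel=False))
# apply the connector or its bundle to this channel
```

The authentication message is handled first because it points away from the connector, so replacing the service's credential is unlikely to fix it.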