# Connect PagerDuty
Source: https://claude.com/docs/claude-tag/admins/connections/pagerduty

Connect PagerDuty to Claude Tag so it can read incidents and on-call schedules. Covers the dedicated account to create, the token fields, and the URL to allow.

Connecting PagerDuty lets Claude read incidents and on-call schedules during incident work in any channel where the connector is on. Claude connects with its own credential, not a person's.

Pair this connector with the PagerDuty plugin from Anthropic's plugin marketplace so Claude knows how to call the API. This connector calls PagerDuty's HTTP API. It isn't an MCP server or a member's personal claude.ai connector.

## Create the credential in PagerDuty

Generate a general-access, read-only API key. A read-write key also lets Claude acknowledge and resolve incidents, so if you use one, [turn the connector on only in a private incident channel](/docs/claude-tag/admins/add-connections#add-a-connection).
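To make the difference between the two key types concrete, here is a minimal sketch that builds (but doesn't send) one read request and one write request. The endpoint paths, headers, and body shape are assumptions based on PagerDuty's REST API v2, so check them against PagerDuty's API reference. The function names are hypothetical, and this isn't how the PagerDuty plugin is implemented.

```python
import json
import urllib.request

API_BASE = "https://api.pagerduty.com"


def build_list_incidents(api_key):
    """Hypothetical helper: a read (GET) request, which a read-only key covers."""
    return urllib.request.Request(
        f"{API_BASE}/incidents",  # Assumed PagerDuty REST API v2 path.
        headers={
            "Authorization": f"Token token={api_key}",  # Assumed auth format.
            "Accept": "application/json",
        },
        method="GET",
    )


def build_set_status(api_key, incident_id, status, from_email):
    """Hypothetical helper: a write (PUT) request, which needs a read-write key."""
    if status not in ("acknowledged", "resolved"):
        raise ValueError("status must be 'acknowledged' or 'resolved'")
    # Assumed body shape for updating a single incident.
    body = {"incident": {"type": "incident_reference", "status": status}}
    return urllib.request.Request(
        f"{API_BASE}/incidents/{incident_id}",
        data=json.dumps(body).encode("utf-8"),
        headers={
            "Authorization": f"Token token={api_key}",
            "Accept": "application/json",
            "Content-Type": "application/json",
            # Assumed: names the PagerDuty user the change is attributed to.
            "From": from_email,
        },
        method="PUT",
    )
```

With a read-only key, PagerDuty should reject the second kind of request, so a mistaken instruction in a channel can't change an incident's status.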

Creating a general-access key requires the PagerDuty Admin or Account Owner role. Users in other roles see only User Token keys, which also work but inherit the permissions of the user who creates them.

PagerDuty's own guide for creating the credential is at [support.pagerduty.com](https://support.pagerduty.com/main/docs/api-access-keys#generate-a-general-access-rest-api-key).
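Before you paste the key into the connect form, you may want to confirm that it can read what Claude needs. This is a minimal sketch, assuming PagerDuty's REST API v2 paths `/incidents` and `/schedules`, its `limit` parameter, and its `Token token=` authorization format. The function name `check_key` and the `PAGERDUTY_API_KEY` environment variable are hypothetical.

```python
import os
import urllib.error
import urllib.request


def check_key(api_key, host="api.pagerduty.com", open_url=urllib.request.urlopen):
    """Hypothetical helper: return the HTTP status of each read endpoint."""
    statuses = {}
    for path in ("/incidents", "/schedules"):  # Assumed REST API v2 paths.
        request = urllib.request.Request(
            f"https://{host}{path}?limit=1",  # One record is enough to test access.
            headers={
                "Authorization": f"Token token={api_key}",  # Assumed auth format.
                "Accept": "application/json",
            },
        )
        try:
            with open_url(request, timeout=10) as response:
                statuses[path] = response.status
        except urllib.error.HTTPError as error:
            # urlopen raises on 4xx and 5xx responses, so record the code instead.
            statuses[path] = error.code
    return statuses


# Hypothetical variable name; reading it here keeps the key out of the script.
if "PAGERDUTY_API_KEY" in os.environ:
    print(check_key(os.environ["PAGERDUTY_API_KEY"]))
```

A `200` for both paths suggests the key can read incidents and schedules. A `401` usually means the key wasn't accepted, and a `403` usually means it lacks permission.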

## Add the connector

Go to [**Organization settings > Claude Tag > Claude's connectors**](https://claude.ai/admin-settings/claude-tag?access=connectors), click **Add**, and select **PagerDuty**. Fill in these fields in the connect form.

| Field | Value |
| :- | :- |
| Claude's API key | The API key you created in PagerDuty |
| Allowed websites | `api.pagerduty.com` (preset) |

PagerDuty accounts in the EU service region use `api.eu.pagerduty.com` instead of `api.pagerduty.com`.

If the connect form offers to include the PagerDuty plugin, leave that box selected; otherwise add the plugin on the [**Skills and plugins**](https://claude.ai/admin-settings/claude-tag?access=plugins) tab.

The first credential you add for a service from the **Claude's connectors** tab is on in every workspace and channel as soon as you save it. To give it narrower reach, see [where a new connector applies](/docs/claude-tag/admins/add-connections#add-a-connection) before you save the connector.

Click **Connect** to save the connector.

The Agent Proxy injects the credential at the network boundary, outside the sandbox. See [how Agent Proxy works](/docs/claude-tag/concepts/agent-identity#agent-proxy).
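As a rough mental model, code in the sandbox sends a request without the real key, and the proxy injects the real key on the way out. The sketch below illustrates that split and isn't the Agent Proxy's implementation. The class and function names are hypothetical. `Authorization: Token token=` is the header format of PagerDuty's REST API.

```python
class CredentialInjector:
    """Hypothetical stand-in for the proxy. It alone holds the API key."""

    def __init__(self, api_key):
        self._api_key = api_key

    def prepare(self, request):
        """Return a copy of the request with the credential added."""
        headers = dict(request["headers"])  # Copy, so the sandbox's dict is unchanged.
        headers["Authorization"] = f"Token token={self._api_key}"
        return {"url": request["url"], "headers": headers}


def sandbox_request(url):
    """Hypothetical sandbox side: builds a request without the real key."""
    return {"url": url, "headers": {}}


proxy = CredentialInjector("example-real-key")
inside = sandbox_request("https://api.pagerduty.com/incidents")
outgoing = proxy.prepare(inside)

print("example-real-key" in inside["headers"].get("Authorization", ""))    # False
print("example-real-key" in outgoing["headers"].get("Authorization", ""))  # True
```

In this model the key appears only on the outgoing copy, so the request the sandbox built never contains it.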

## Verify the connection

In a channel where the connector is on, start a new thread and ask:

```text wrap theme={null}
@Claude what can you access from this channel?
```

PagerDuty appears in the list once the connector is live. New threads pick up the connector on their own; in an existing thread, ask Claude to use the service by name.

## Related resources

* [What this connection adds](/docs/claude-tag/users/use-cases/watch-monitors): the monitoring use cases
* [Give Claude access](/docs/claude-tag/admins/add-connections): the full credential-type and allowed-hosts reference