# Connect Salesforce
Source: https://claude.com/docs/claude-tag/admins/connections/salesforce

Connect Salesforce to Claude Tag so it can read and update CRM records. This page covers the connected app to create, the client credential fields to fill in, and the host to allow.

Connecting Salesforce lets Claude read accounts, contacts, opportunities, and cases (and write to them, if you grant write access) in any channel where the connector is on. The connector uses the OAuth 2.0 client credentials flow, so Claude connects with its own credential, not a person's.

## Create the credential in Salesforce

Create a connected app (or External Client App) with the client credentials flow enabled, and set a dedicated integration user as the app's run-as user. Salesforce's guide is [Configure a Connected App for the OAuth 2.0 Client Credentials Flow](https://help.salesforce.com/s/articleView?id=xcloud.remoteaccess_oauth_client_credentials_flow.htm&type=5).

You'll need these values from Salesforce:

* The app's **Consumer Key** (the client ID), from its **Settings** tab
* The app's **Consumer Secret** (the client secret)
* Your org's My Domain host (for example `yourcompany.my.salesforce.com`)
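
To check these three values before you enter them in Claude, you can request a token yourself. This is a minimal sketch of a standard client credentials request, assuming your org accepts the client ID and secret as form fields at `/services/oauth2/token`. The function names are hypothetical, and this is not the connector's own code.

```python
import json
import urllib.parse
import urllib.request


def build_token_request(host: str, client_id: str, client_secret: str) -> urllib.request.Request:
    """Hypothetical helper: build the client credentials token request."""
    # Assumption: the ID and secret are sent as form fields in the request body.
    body = urllib.parse.urlencode(
        {
            "grant_type": "client_credentials",
            "client_id": client_id,  # the app's Consumer Key
            "client_secret": client_secret,  # the app's Consumer Secret
        }
    ).encode("ascii")
    return urllib.request.Request(
        f"https://{host}/services/oauth2/token",
        data=body,
        headers={"Content-Type": "application/x-www-form-urlencoded"},
        method="POST",
    )


def fetch_access_token(host: str, client_id: str, client_secret: str) -> str:
    """Hypothetical helper: send the request and return the access token."""
    request = build_token_request(host, client_id, client_secret)
    # urlopen raises urllib.error.HTTPError if Salesforce rejects the request.
    with urllib.request.urlopen(request, timeout=30) as response:
        return json.load(response)["access_token"]
```

If `fetch_access_token("yourcompany.my.salesforce.com", key, secret)` returns a token, the host, key, and secret work together. Load the secret from an environment variable rather than writing it into the script.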

Assign the integration user a Permission Set scoped to the objects and fields Claude should reach. Read-only is the recommended starting point.
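
One way to confirm the Permission Set is read-only is to ask the Salesforce REST API what the integration user can do. This sketch assumes you have an access token for that user and that your org supports API version `v60.0`. The helper names are hypothetical, and it checks object-level access only, not field-level access.

```python
import json
import urllib.request

API_VERSION = "v60.0"  # assumption: use a version your org supports
WRITE_FLAGS = ("createable", "updateable", "deletable")


def fetch_global_describe(host: str, token: str) -> dict:
    """Hypothetical helper: list objects as seen by the token's user."""
    request = urllib.request.Request(
        f"https://{host}/services/data/{API_VERSION}/sobjects/",
        headers={"Authorization": f"Bearer {token}"},
    )
    with urllib.request.urlopen(request, timeout=30) as response:
        return json.load(response)


def write_access(describe: dict, names: set) -> dict:
    """Hypothetical helper: map each named object to its enabled write flags."""
    return {
        sobject["name"]: [flag for flag in WRITE_FLAGS if sobject.get(flag)]
        for sobject in describe["sobjects"]
        if sobject["name"] in names
    }
```

For a read-only setup, passing the describe result and `{"Account", "Contact", "Opportunity", "Case"}` to `write_access` should return an empty list for each object.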

## Add the connector

Go to [**Organization settings > Claude Tag > Claude's connectors**](https://claude.ai/admin-settings/claude-tag?access=connectors), click **Add**, and select **Salesforce**. Fill in these fields in the connect form.

| Field | Value |
| :- | :- |
| Client ID | The app's Consumer Key |
| Client secret | The app's Consumer Secret |
| Token URL | Your org's token endpoint, `https://yourcompany.my.salesforce.com/services/oauth2/token` |
| Scopes (optional) | On the **Advanced** tab. Leave empty unless your app requires specific scopes |
| Allowed websites | Your org's host, for example `yourcompany.my.salesforce.com` |
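
**Token URL** and **Allowed websites** both come from the My Domain host: the first is a full URL, the second is the bare host. This small sketch shows that relationship; the `connector_fields` helper is hypothetical, and it assumes the value you paste is either the host or a URL on that host.

```python
from urllib.parse import urlsplit


def connector_fields(my_domain: str) -> dict:
    """Hypothetical helper: derive the two host-based form values."""
    value = my_domain.strip()
    # urlsplit only finds a hostname after "//", so add a scheme to a bare host.
    if "://" not in value:
        value = f"https://{value}"
    host = urlsplit(value).hostname
    if not host:
        raise ValueError(f"no host found in {my_domain!r}")
    return {
        "Token URL": f"https://{host}/services/oauth2/token",
        "Allowed websites": host,  # host only: no scheme, no path
    }


print(connector_fields("https://yourcompany.my.salesforce.com/"))
```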

The first credential you add for a service from the **Claude's connectors** tab turns on in every workspace and channel as soon as you save it. To give it narrower reach, see [where a new connector applies](/docs/claude-tag/admins/add-connections#add-a-connection) before you save the connector.

The **Allowed websites** field shows an example host that doesn't resolve. Enter your org's host there, then click **Connect** to save the connector.

To change the host later, go to [**Organization settings > Claude Tag > Claude's connectors**](https://claude.ai/admin-settings/claude-tag?access=connectors), click **Salesforce**, open the menu on the credential's row in the **Access from** table, and click **Edit**. In the **Edit connection** dialog, the **Allowed websites** setting is labeled **Allowed hosts**. Change the host there and click **Save**.

The Agent Proxy injects the credential at the network boundary, outside the sandbox. See [how Agent Proxy works](/docs/claude-tag/concepts/agent-identity#agent-proxy).
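
As a rough mental model only, injection at the boundary means the sandbox sends a request without the secret and the proxy adds it on the way out. This sketch is not the Agent Proxy's code, and `inject_credential` is a name made up for the example.

```python
from urllib.parse import urlsplit


def inject_credential(url: str, headers: dict, allowed_hosts: set, allowlist: set, token: str) -> dict:
    """Simplified model of a proxy step; returns the outbound headers."""
    outbound = dict(headers)  # copy, so the sandbox's headers never hold the token
    parts = urlsplit(url)
    if parts.hostname in allowed_hosts:
        # Rule match: the credential is attached at the boundary.
        outbound["Authorization"] = f"Bearer {token}"
    elif parts.hostname not in allowlist:
        # No match: the request is blocked.
        raise PermissionError(f"blocked: {parts.hostname}")
    # An allowlist-only match goes out without the credential.
    return outbound
```

In an Anthropic-hosted environment, a request to a host that only an allowed domain or the environment's network access setting covers goes without the credential, and a request that no allow layer covers is blocked, so a mistyped host would be unreachable unless another layer covers it.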

## Verify the connection

Start a new thread in a channel where the connector is on, and send:

```text wrap theme={null}
@Claude list the five most recently modified Opportunities in Salesforce.
```

Check the integration user's login history in Salesforce Setup to confirm the call authenticated as that user.
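
You can also cross-check both results with SOQL through the Salesforce REST API. This sketch is one plausible version, not necessarily the query Claude runs. It assumes API version `v60.0` and an access token allowed to read the queried objects (`LoginHistory` may need extra permissions); the helper names are hypothetical.

```python
import json
import re
import urllib.parse
import urllib.request

API_VERSION = "v60.0"  # assumption: use a version your org supports

# The five most recently modified Opportunities, to compare with Claude's answer.
RECENT_OPPORTUNITIES = (
    "SELECT Id, Name, LastModifiedDate FROM Opportunity "
    "ORDER BY LastModifiedDate DESC LIMIT 5"
)


def login_history_query(user_id: str) -> str:
    """Hypothetical helper: the ten latest logins for one user."""
    # Salesforce IDs are 15 or 18 alphanumeric characters; reject anything else.
    if not re.fullmatch(r"[A-Za-z0-9]{15}(?:[A-Za-z0-9]{3})?", user_id):
        raise ValueError(f"not a Salesforce ID: {user_id!r}")
    return (
        "SELECT LoginTime, Application, Status FROM LoginHistory "
        f"WHERE UserId = '{user_id}' ORDER BY LoginTime DESC LIMIT 10"
    )


def query_url(host: str, soql: str) -> str:
    """Hypothetical helper: URL-encode a SOQL query for the query endpoint."""
    params = urllib.parse.urlencode({"q": soql})
    return f"https://{host}/services/data/{API_VERSION}/query?{params}"


def run_query(host: str, token: str, soql: str) -> list:
    """Hypothetical helper: run the query and return the first batch of records."""
    request = urllib.request.Request(
        query_url(host, soql), headers={"Authorization": f"Bearer {token}"}
    )
    with urllib.request.urlopen(request, timeout=30) as response:
        return json.load(response)["records"]
```

If you request your own token through the same app, it will likely show up as a login for the same integration user, so match `LoginTime` against when you sent the message.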

## Related resources

* [Pull deal and account state](/docs/claude-tag/users/use-cases/pull-deal-state): what this connection adds