# Connect Sentry
Source: https://claude.com/docs/claude-tag/admins/connections/sentry

Connect Sentry to Claude Tag so it can pull errors and stack traces into threads. Covers the dedicated account to create, the token fields, and the URL to allow.

Connecting Sentry lets Claude pull errors and stack traces into incident threads in any channel where the connector is on. Claude connects with its own credential, not a person's.

Pair this connector with the Sentry plugin from Anthropic's plugin marketplace so Claude knows how to call the API. This connector calls Sentry's HTTP API. It isn't an MCP server or a member's personal claude.ai connector.
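
To illustrate what pulling a stack trace over the HTTP API can involve, here is a minimal sketch that builds the URL for an issue's latest event and flattens its exception data into text. It is not the plugin's code. The endpoint path and the response fields (`entries`, `stacktrace`, `frames`, `lineNo`) are assumptions to check against Sentry's API reference, and the helper names and sample event are hypothetical.

```python
def latest_event_url(base_url, org_slug, issue_id):
    # Assumed endpoint path; confirm it in Sentry's API reference.
    return f"{base_url}/api/0/organizations/{org_slug}/issues/{issue_id}/events/latest/"


def format_stack_trace(event):
    """Hypothetical helper: one line per exception, then one line per frame."""
    lines = []
    # Assumed response shape: exceptions live in entries of type "exception".
    for entry in event.get("entries", []):
        if entry.get("type") != "exception":
            continue
        for exc in entry["data"].get("values") or []:
            lines.append(f"{exc.get('type')}: {exc.get('value')}")
            # An exception may have no stack trace, so fall back to no frames.
            frames = (exc.get("stacktrace") or {}).get("frames") or []
            for frame in frames:
                location = f"{frame.get('filename')}:{frame.get('lineNo')}"
                lines.append(f"  {location} in {frame.get('function')}")
    return "\n".join(lines)


# Made-up event, used only to exercise the helper.
sample_event = {
    "entries": [
        {
            "type": "exception",
            "data": {
                "values": [
                    {
                        "type": "KeyError",
                        "value": "user_id",
                        "stacktrace": {
                            "frames": [
                                {"filename": "app.py", "lineNo": 12, "function": "handle"}
                            ]
                        },
                    }
                ]
            },
        }
    ]
}

print(format_stack_trace(sample_event))
```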

## Create the credential in Sentry

Create an internal-integration token in Sentry (Settings → Developer Settings → Internal Integrations) rather than a user auth token, so access isn't tied to a person. Scope it to the projects Claude should read.

Sentry's own guide for creating the credential is at [docs.sentry.io](https://docs.sentry.io/integrations/integration-platform/internal-integration/).
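
Before you paste the token into Claude Tag, you may want to check which projects it can read. The following is a minimal sketch, assuming Sentry accepts the token as a bearer token and lists projects at `/api/0/organizations/<org>/projects/`. The `SENTRY_TOKEN` and `SENTRY_ORG` variables and the helper names are hypothetical.

```python
import json
import os
import urllib.request


def projects_request(base_url, org_slug, token):
    # Assumed endpoint and bearer-token header; confirm both in Sentry's API reference.
    url = f"{base_url}/api/0/organizations/{org_slug}/projects/"
    return urllib.request.Request(url, headers={"Authorization": f"Bearer {token}"})


def project_slugs(payload):
    # Assumes the response is a JSON array of projects that each have a "slug".
    return sorted(project["slug"] for project in payload)


# Hypothetical environment variables; the network call runs only when both are set.
token = os.environ.get("SENTRY_TOKEN")
org = os.environ.get("SENTRY_ORG")
if token and org:
    request = projects_request("https://sentry.io", org, token)
    with urllib.request.urlopen(request, timeout=10) as response:
        # Reads a single response; this sketch does not follow pagination.
        print(project_slugs(json.load(response)))
```

Reading the token from the environment keeps it out of the script itself.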

## Add the connector

Go to [**Organization settings > Claude Tag > Claude's connectors**](https://claude.ai/admin-settings/claude-tag?access=connectors), click **Add**, and select **Sentry**. Fill in these fields in the connect form.

| Field | Value |
| :- | :- |
| Claude's auth token | The internal-integration token from Sentry |
| Allowed websites | `sentry.io` (preset) |

For self-hosted Sentry, enter your own hostname in **Allowed websites** instead of `sentry.io`.
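
If you only have the full URL of a self-hosted instance, this small sketch reduces it to a hostname. It assumes the field takes a bare hostname in the same form as the `sentry.io` preset, with no scheme, port, or path. The helper name and `sentry.example.com` are hypothetical.

```python
from urllib.parse import urlsplit


def allowed_website(sentry_url):
    """Hypothetical helper: reduce a Sentry URL to a bare hostname."""
    # urlsplit only parses a host when the URL has a scheme, so add one if missing.
    if "://" not in sentry_url:
        sentry_url = f"https://{sentry_url}"
    # .hostname drops the port and path and lowercases the host.
    host = urlsplit(sentry_url).hostname
    if not host:
        raise ValueError(f"no hostname in {sentry_url!r}")
    return host


# Placeholder self-hosted URL.
print(allowed_website("https://sentry.example.com:9000/settings/"))  # sentry.example.com
```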

If the connect form offers to include the Sentry plugin, leave that box selected; otherwise, add the plugin on the [**Skills and plugins**](https://claude.ai/admin-settings/claude-tag?access=plugins) tab.

The first credential you add for a service from the **Claude's connectors** tab is on in every workspace and channel as soon as you save it. To give it narrower reach, see [where a new connector applies](/docs/claude-tag/admins/add-connections#add-a-connection) before you save. When you're ready, click **Connect** to save the connector.

The Agent Proxy injects the credential at the network boundary, outside the sandbox. See [how Agent Proxy works](/docs/claude-tag/concepts/agent-identity#agent-proxy).
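
The idea behind boundary injection can be sketched as a toy model: the sandbox sends a request without the token, and a component outside it adds the credential for an allowed host. This is not the Agent Proxy's implementation, and all names here are for illustration.

```python
from urllib.parse import urlsplit


def inject_credential(url, headers, allowed_hosts, credential_store):
    """Hypothetical proxy step that runs outside the sandbox."""
    parts = urlsplit(url)
    # A request to a host that isn't allowed is blocked, not sent.
    if parts.hostname not in allowed_hosts:
        raise PermissionError(f"not an allowed destination: {url}")
    # A host allowed without a credential passes with none attached.
    if parts.hostname not in credential_store:
        return dict(headers)
    # Return a new dict so the sandbox's own headers never hold the token.
    return {**headers, "Authorization": f"Bearer {credential_store[parts.hostname]}"}


allowed_hosts = {"sentry.io"}

# Placeholder token, held in a separate credential store outside the sandbox.
credential_store = {"sentry.io": "placeholder-token"}

sandbox_headers = {"Accept": "application/json"}
outbound_headers = inject_credential(
    "https://sentry.io/api/0/", sandbox_headers, allowed_hosts, credential_store
)
```

In this model, code running in the sandbox can reach Sentry without ever reading the token.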

## Verify the connection

Start a new thread in a channel where the connector is on, and ask:

```text wrap theme={null}
@Claude what can you access from this channel?
```

Sentry appears in Claude's reply once the connector is live. New threads pick up the connector automatically; in an existing thread, ask Claude to use Sentry by name.

## Related resources

* [What this connection adds](/docs/claude-tag/users/use-cases/watch-monitors): the monitoring use cases
* [Give Claude access](/docs/claude-tag/admins/add-connections): the full credential-type and allowed-hosts reference