# Connect Snowflake
Source: https://claude.com/docs/claude-tag/admins/connections/snowflake

Connect Snowflake to Claude Tag so it can run read-only queries on your warehouse. This page covers the dedicated user to create, the access token field, and the host to allow.

Connecting Snowflake lets Claude run queries against your warehouse in any channel where the connector is on. Claude connects with its own credential, not a person's.

This connector calls Snowflake's HTTP API and is separate from members' personal claude.ai connectors.

## Create the credential in Snowflake

Create a dedicated Snowflake user for the agent, and give it a read-only role scoped to the databases and schemas Claude should query. In Snowsight (Snowflake's web interface), go to **Governance & security**, then **Users & roles**, and generate a programmatic access token for that user. Tokens expire after 15 days by default, so plan to rotate the credential before then.
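
If you'd rather script the user and role, this minimal sketch prints one possible set of SQL statements to review and run yourself, plus a date to rotate the token by. The user, role, warehouse, and schema names are hypothetical, as are both helper functions. Using `TYPE = SERVICE`, granting on future objects, and rotating three days early are assumptions, not requirements of the connector.

```python
from datetime import date, timedelta

# Hypothetical names: replace them with your own.
USER = "CLAUDE_TAG_USER"
ROLE = "CLAUDE_TAG_READER"
WAREHOUSE = "ANALYTICS_WH"
SCHEMAS = ["ANALYTICS.SALES", "ANALYTICS.MARKETING"]  # DATABASE.SCHEMA


def setup_statements(user, role, warehouse, schemas):
    """Hypothetical helper: return SQL for a read-only role and its user."""
    statements = [
        f"CREATE ROLE IF NOT EXISTS {role}",
        f"GRANT USAGE ON WAREHOUSE {warehouse} TO ROLE {role}",
    ]
    # Grant USAGE once per distinct database.
    for database in sorted({schema.split(".")[0] for schema in schemas}):
        statements.append(f"GRANT USAGE ON DATABASE {database} TO ROLE {role}")
    for schema in schemas:
        statements.append(f"GRANT USAGE ON SCHEMA {schema} TO ROLE {role}")
        # SELECT only. Assumption: future tables and views should be readable too.
        for kind in ("TABLES", "VIEWS"):
            for scope in ("ALL", "FUTURE"):
                statements.append(
                    f"GRANT SELECT ON {scope} {kind} IN SCHEMA {schema} TO ROLE {role}"
                )
    # Assumption: the dedicated user is a service user.
    statements.append(
        f"CREATE USER IF NOT EXISTS {user} TYPE = SERVICE "
        f"DEFAULT_ROLE = {role} DEFAULT_WAREHOUSE = {warehouse}"
    )
    statements.append(f"GRANT ROLE {role} TO USER {user}")
    return statements


def rotate_by(created, lifetime_days=15, margin_days=3):
    """Hypothetical helper: 15 is the default lifetime, 3 is an assumed margin."""
    return created + timedelta(days=lifetime_days - margin_days)


for statement in setup_statements(USER, ROLE, WAREHOUSE, SCHEMAS):
    print(statement + ";")
print("-- rotate the token by", rotate_by(date.today()))
```

The role receives only `USAGE` and `SELECT`. Every Snowflake user also holds the `PUBLIC` role, so check what `PUBLIC` can reach in your account.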

Snowflake's guide for programmatic access tokens is at [docs.snowflake.com](https://docs.snowflake.com/en/user-guide/programmatic-access-tokens). The connector authenticates with this token; key-pair authentication isn't supported.
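
To try the token before you save it, you can send a small query to Snowflake yourself. This minimal sketch assumes Snowflake's SQL API (`/api/v2/statements`) with the token as a bearer credential; the connector may call different endpoints. Both function names are hypothetical.

```python
import json
import urllib.request


def build_check_request(host, token):
    """Hypothetical helper: build (but don't send) a small identity query."""
    body = {"statement": "SELECT CURRENT_USER(), CURRENT_ROLE()", "timeout": 30}
    return urllib.request.Request(
        # Assumption: the SQL API endpoint, which the connector may not use.
        url=f"https://{host}/api/v2/statements",
        data=json.dumps(body).encode("utf-8"),
        headers={
            "Authorization": f"Bearer {token}",
            "X-Snowflake-Authorization-Token-Type": "PROGRAMMATIC_ACCESS_TOKEN",
            "Content-Type": "application/json",
            "Accept": "application/json",
        },
        method="POST",
    )


def check_token(host, token):
    """Hypothetical helper: send the query and return the first result row."""
    request = build_check_request(host, token)
    # urlopen raises HTTPError on a 4xx or 5xx status, such as a rejected token.
    with urllib.request.urlopen(request, timeout=60) as response:
        if response.status != 200:
            raise RuntimeError(f"no result yet: HTTP {response.status}")
        return json.load(response)["data"][0]
```

Call `check_token("yourorg-youraccount.snowflakecomputing.com", token)` and confirm that the row names the dedicated user and its read-only role. If a network policy applies to the user, a request from your machine may be treated differently from one that Claude sends.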

## Add the connector

Go to [**Organization settings > Claude Tag > Claude's connectors**](https://claude.ai/admin-settings/claude-tag?access=connectors), click **Add**, and select **Snowflake**. Fill in these fields in the connect form.

| Field | Value |
| :- | :- |
| Claude's programmatic access token | The token you generated for the dedicated Snowflake user |
| Allowed websites | Your account's host, for example `yourorg-youraccount.snowflakecomputing.com` |

The first credential you add for a service from the **Claude's connectors** tab is on in every workspace and channel as soon as you save it. To give it narrower reach, see [where a new connector applies](/docs/claude-tag/admins/add-connections#add-a-connection) before you save the connector.

The **Allowed websites** field shows `*.snowflakecomputing.com` only as a hint, and a wildcard under `snowflakecomputing.com` can't be saved. Enter your account's host there, then click **Connect** to save the connector.
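
The host rule can be sketched as a small check that reduces an account URL to a bare host and rejects wildcards. The `allowed_host` function is hypothetical and isn't the form's own validation, and it assumes your account's host ends in `.snowflakecomputing.com`, as in the table's example.

```python
from urllib.parse import urlsplit

# Assumption: the account host uses this domain.
SUFFIX = ".snowflakecomputing.com"


def allowed_host(value):
    """Hypothetical helper: return a single host for Allowed websites."""
    text = value.strip()
    if "://" not in text:
        # urlsplit needs a scheme or a leading // to recognize the host.
        text = "https://" + text
    # hostname drops the scheme, port, and path, and lowercases the result.
    host = urlsplit(text).hostname or ""
    if "*" in host:
        raise ValueError("a wildcard can't be saved; enter your account's host")
    if not host.endswith(SUFFIX) or host == SUFFIX:
        raise ValueError(f"expected a host ending in {SUFFIX}")
    return host


print(allowed_host("https://yourorg-youraccount.snowflakecomputing.com/"))
# prints yourorg-youraccount.snowflakecomputing.com
```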

To change the host later, go to [**Organization settings > Claude Tag > Claude's connectors**](https://claude.ai/admin-settings/claude-tag?access=connectors), click **Snowflake**, open the menu on the credential's row in the **Access from** table, and click **Edit**. In the **Edit connection** dialog, the **Allowed websites** setting is labeled **Allowed hosts**. Change the host there and click **Save**.

The Agent Proxy injects the credential at the network boundary, outside the sandbox. See [how Agent Proxy works](/docs/claude-tag/concepts/agent-identity#agent-proxy).
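
As a rough mental model, this toy sketch shows what injection at the boundary can look like: the sandbox builds a request with no secret, and a separate step adds the token on the way out. It isn't the Agent Proxy's implementation. The names are hypothetical.

```python
from urllib.parse import urlsplit

# Hypothetical credential store, outside the sandbox: host -> token.
CREDENTIALS = {"yourorg-youraccount.snowflakecomputing.com": "placeholder-token"}


def outgoing_headers(url, sandbox_headers, credentials):
    """Hypothetical helper: return the headers sent upstream."""
    headers = dict(sandbox_headers)  # copy, so the sandbox's dict is unchanged
    host = urlsplit(url).hostname
    # This sketch attaches the token only for the host it is stored under.
    token = credentials.get(host)
    if token is not None:
        # Snowflake's HTTP API accepts the token as a bearer credential.
        headers["Authorization"] = f"Bearer {token}"
    return headers


sandbox = {"Accept": "application/json"}
sent = outgoing_headers(
    "https://yourorg-youraccount.snowflakecomputing.com/", sandbox, CREDENTIALS
)
print("Authorization" in sent, "Authorization" in sandbox)  # prints True False
```

In this model, only the outgoing copy of the headers carries the token.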

## Verify the connection

Start a new thread in a channel where the connector is on, and ask:

```text
@Claude what can you access from this channel?
```

Snowflake appears in Claude's reply once the connector is live. New threads pick up the connector on their own; in an existing thread, ask Claude to use Snowflake by name.

## Related resources

* [What this connection adds](/docs/claude-tag/users/use-cases/answer-data-questions): warehouse questions answered with charts in the thread
* [Give Claude access](/docs/claude-tag/admins/add-connections): the full credential-type and allowed-hosts reference