# Connect Stripe
Source: https://claude.com/docs/claude-tag/admins/connections/stripe

Connect Stripe to Claude Tag so it can answer billing and subscription questions. This page covers the credential to create, the connect form fields, and the host to allow.

Connecting Stripe lets Claude answer billing and subscription questions in any channel where the connector is on. Claude connects with its own credential, not a person's.

Pair this connector with the Stripe plugin from Anthropic's plugin marketplace so Claude knows how to call the API. Add the plugin on the [**Skills and plugins**](https://claude.ai/admin-settings/claude-tag?access=plugins) tab. This connector calls Stripe's HTTP API. It isn't an MCP server or a member's personal claude.ai connector.

## Create the credential in Stripe

Use a restricted key with read-only resource permissions, not your account's full secret key. Consider connecting with a test-mode key first.

Stripe's own guide for creating the credential is at [docs.stripe.com](https://docs.stripe.com/keys).
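Before you share the key with Claude, you can confirm you copied the right kind. This minimal sketch relies on Stripe's key prefixes (`rk_` for restricted, `sk_` for secret, `pk_` for publishable, each followed by `test` or `live`). The helper name `describe_stripe_key` and the sample key are hypothetical.

```python
# Stripe key prefixes and the key type each one indicates.
KEY_TYPES = {"rk": "restricted", "sk": "secret", "pk": "publishable"}
MODES = ("test", "live")


def describe_stripe_key(key: str) -> tuple[str, str]:
    """Hypothetical helper: return (key type, mode) from the key's prefix."""
    # Split into prefix, mode, and the remaining secret portion.
    parts = key.strip().split("_", 2)
    if (
        len(parts) != 3
        or parts[0] not in KEY_TYPES
        or parts[1] not in MODES
        or not parts[2]
    ):
        raise ValueError("Not a recognized Stripe API key format")
    return KEY_TYPES[parts[0]], parts[1]


# Placeholder value, not a real key.
print(describe_stripe_key("rk_test_placeholder"))  # ('restricted', 'test')
```

The prefix shows only the key type and mode. It doesn't show which permissions the key has, so check those in the Stripe Dashboard.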

## Add the connector

Go to [**Organization settings > Claude Tag > Claude's connectors**](https://claude.ai/admin-settings/claude-tag?access=connectors), click **Add**, and select **Stripe**. Fill in these fields in the connect form.

| Field | Value |
| :- | :- |
| Claude's secret key | The secret key from Stripe |
| Allowed websites | `api.stripe.com` (preset) |

The **Claude's secret key** field accepts a restricted key. The label is only the field's name; it doesn't limit the key type.
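To check that the key can read from `api.stripe.com` before you paste it into the form, you can send a small read-only request yourself. This is a sketch, assuming you granted the key read access to subscriptions and invoices. The function names and the `STRIPE_RESTRICTED_KEY` environment variable are hypothetical.

```python
import os
import urllib.error
import urllib.request

API_BASE = "https://api.stripe.com/v1"
# Assumption: the restricted key has read access to these resources.
RESOURCES = ("subscriptions", "invoices")


def build_probe(key: str, resource: str) -> urllib.request.Request:
    """Hypothetical helper: build a GET request that lists at most one object."""
    return urllib.request.Request(
        f"{API_BASE}/{resource}?limit=1",
        headers={"Authorization": f"Bearer {key}"},
        method="GET",
    )


def probe_status(key: str, resource: str) -> int:
    """Hypothetical helper: send the probe and return the HTTP status code."""
    try:
        with urllib.request.urlopen(build_probe(key, resource), timeout=10) as resp:
            return resp.status
    except urllib.error.HTTPError as err:
        # urlopen raises on 4xx and 5xx responses; report the code instead.
        return err.code


if __name__ == "__main__":
    # Hypothetical variable name; reading it keeps the key out of the source file.
    api_key = os.environ.get("STRIPE_RESTRICTED_KEY")
    if api_key:
        for name in RESOURCES:
            print(name, probe_status(api_key, name))
    else:
        print("Set STRIPE_RESTRICTED_KEY to run the check.")
```

A `200` means the key can read that resource. Stripe returns `401` when the key isn't valid and `403` when the key lacks permission for the request.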

The first credential you add for a service from the **Claude's connectors** tab turns on in every workspace and channel as soon as you save it. To give it narrower reach, read [where a new connector applies](/docs/claude-tag/admins/add-connections#add-a-connection) before saving. When you're ready, click **Connect** to save the connector.

The Agent Proxy injects the credential at the network boundary, outside the sandbox. See [how Agent Proxy works](/docs/claude-tag/concepts/agent-identity#agent-proxy).

## Verify the connection

Start a new thread in a channel where the connector is on and ask:

```text wrap theme={null}
@Claude what can you access from this channel?
```

Stripe appears in Claude's reply once the connector is live. New threads pick up the connector automatically; in an existing thread, ask Claude to use Stripe by name.

## Related resources

* [Give Claude access](/docs/claude-tag/admins/add-connections): the full credential-type and allowed-hosts reference