# Connect Vercel
Source: https://claude.com/docs/claude-tag/admins/connections/vercel

Connect Vercel to Claude Tag so it can check deployment status and logs. This page covers the dedicated account to create, the connect form fields to fill in, and the URL to allow.

Connecting Vercel lets Claude check deployment status and logs in any channel where the connector is on. Claude connects with its own credential, not a person's.

Pair this connector with the Vercel plugin from Anthropic's plugin marketplace so Claude knows how to call the API. Add the plugin on the [**Skills and plugins**](https://claude.ai/admin-settings/claude-tag?access=plugins) tab. This connector calls Vercel's HTTP API. It isn't an MCP server or a member's personal claude.ai connector.
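
To give a sense of what "calls Vercel's HTTP API" means in practice, here is a minimal sketch of the URLs a status check and a log lookup might use. The `/v6/deployments` and `/v3/deployments/{id}/events` paths and the `teamId` and `limit` parameters are assumptions based on Vercel's public REST API, so confirm them against Vercel's current reference. The helper names and IDs are hypothetical, and this isn't the plugin's code.

```python
from urllib.parse import quote, urlencode

API_BASE = "https://api.vercel.com"


def deployments_url(team_id: str, limit: int = 5) -> str:
    """Hypothetical helper: URL that lists a team's recent deployments."""
    # Assumption: path version and query parameter names match Vercel's REST API.
    query = urlencode({"teamId": team_id, "limit": limit})
    return f"{API_BASE}/v6/deployments?{query}"


def deployment_events_url(deployment_id: str, team_id: str) -> str:
    """Hypothetical helper: URL that returns one deployment's log events."""
    # Percent-encode the ID so it stays a single path segment.
    segment = quote(deployment_id, safe="")
    query = urlencode({"teamId": team_id})
    # Assumption: the events path and its version match Vercel's REST API.
    return f"{API_BASE}/v3/deployments/{segment}/events?{query}"


# "team_example" and "dpl_example" are placeholder IDs.
print(deployments_url("team_example"))
print(deployment_events_url("dpl_example", "team_example"))
```

Both URLs share the host `api.vercel.com`, so a single allowed website covers them.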

## Create the credential in Vercel

Create the access token from a dedicated team member seat, and scope it to the team rather than to your personal account.

For the steps, see Vercel's own guide to access tokens at [vercel.com](https://vercel.com/kb/guide/how-do-i-use-a-vercel-api-access-token).
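
If you want to confirm the token can reach your team before you add the connector, a quick check could look like this sketch. It assumes Vercel accepts the token as a `Bearer` value in the `Authorization` header and serves team details at `/v2/teams/{teamId}`. The function names and the `VERCEL_TOKEN` and `VERCEL_TEAM_ID` environment variables are hypothetical.

```python
import os
import urllib.error
import urllib.request
from urllib.parse import quote


def build_team_request(token: str, team_id: str) -> urllib.request.Request:
    """Hypothetical helper: build a GET request for one team's details."""
    # Assumption: this path and Bearer authentication match Vercel's REST API.
    url = "https://api.vercel.com/v2/teams/" + quote(team_id, safe="")
    return urllib.request.Request(url, headers={"Authorization": f"Bearer {token}"})


def check_token(token: str, team_id: str) -> int:
    """Hypothetical helper: send the request and return the HTTP status code."""
    request = build_team_request(token, team_id)
    try:
        with urllib.request.urlopen(request, timeout=10) as response:
            return response.status
    except urllib.error.HTTPError as error:
        # urlopen raises for 4xx and 5xx responses; report the code instead.
        return error.code


# Hypothetical variable names. The network call runs only when both are set.
env_token = os.environ.get("VERCEL_TOKEN")
env_team_id = os.environ.get("VERCEL_TEAM_ID")
if env_token and env_team_id:
    print(check_token(env_token, env_team_id))
```

A `200` suggests the token can see the team. A `401` or `403` usually points to an invalid token or the wrong scope. Reading the token from the environment keeps it out of the script.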

## Add the connector

Go to [**Organization settings > Claude Tag > Claude's connectors**](https://claude.ai/admin-settings/claude-tag?access=connectors), click **Add**, and select **Vercel**. In the connect form, fill in these fields:

| Field | Value |
| :- | :- |
| Claude's access token | The access token from Vercel |
| Allowed websites | `api.vercel.com` (preset) |

The first credential you add for a service from the **Claude's connectors** tab turns on in every workspace and channel as soon as you save it. To give it narrower reach, see [where a new connector applies](/docs/claude-tag/admins/add-connections#add-a-connection) before you save. When you're ready, click **Connect** to save the connector.

The Agent Proxy injects the credential at the network boundary, outside the sandbox. See [how Agent Proxy works](/docs/claude-tag/concepts/agent-identity#agent-proxy).
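
The general idea of injecting a credential at the boundary can be sketched as below. This is a simplified model, not the Agent Proxy's code. The credential is attached as a `Bearer` header only for requests to an allowed host. The `outbound_headers` and `ALLOWED_HOSTS` names are hypothetical.

```python
from urllib.parse import urlsplit

# Mirrors the "Allowed websites" value from the connect form.
ALLOWED_HOSTS = {"api.vercel.com"}


def outbound_headers(url: str, headers: dict, credential: str) -> dict:
    """Hypothetical model: return the headers to send upstream for this URL."""
    parts = urlsplit(url)
    # Only requests to an allowed host get the credential.
    if parts.hostname not in ALLOWED_HOSTS:
        return dict(headers)
    result = dict(headers)
    result["Authorization"] = f"Bearer {credential}"
    return result


# The caller's headers carry no token; "example-token" is a placeholder.
sandbox_headers = {"Accept": "application/json"}
sent = outbound_headers("https://api.vercel.com/", sandbox_headers, "example-token")
```

In this model the function returns a new dictionary, so the caller's own headers never hold the token. Matching the full hostname also keeps a look-alike host such as `api.vercel.com.example.net` from receiving it.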

## Verify the connection

In a channel where the connector is on, start a new thread and ask:

```text
@Claude what can you access from this channel?
```

Vercel appears in Claude's list once the connector is live. New threads pick up the connector on their own. In an existing thread, ask Claude to use the service by name, for example `@Claude use Vercel to check the latest deployment's status`.

## Related resources

* [Give Claude access](/docs/claude-tag/admins/add-connections): the full credential-type and allowed-hosts reference